---
name: ai-inventory
description: >
  EU AI Act per-system inventory — track each AI system's role (provider,
  deployer, importer, distributor, authorized representative, product
  manufacturer) and risk tier (prohibited, high-risk, limited, minimal,
  GPAI, GPAI+systemic). Role and tier are assessed per system, not per
  company. Use when the user says "ai inventory", "add an ai system",
  "what systems do we have", "classify this ai system", "eu ai act
  register", or "ai system registry".
argument-hint: "[list | add | edit <id> | classify <id> | show <id>]"
---

# /ai-inventory

## When this runs

The user wants to manage their AI system inventory under the EU AI Act. The
core idea the skill exists to enforce: **role and tier are per-system, not
per-company.** A single organization can be a *provider* of System A, a
*deployer* of System B, and an *importer* of System C. Each combination
triggers a different set of obligations under the AI Act. The inventory
exists so those assessments are tracked where you can find them — the
obligations themselves are derived in conversation, not from a table.
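
A minimal sketch of that idea as a data shape: the assessment hangs off each
system, and the organization's roles are only ever a summary over those
entries. The roles mirror Systems A, B, and C; the tiers and the names
`Assessment` and `roles_held` are hypothetical.

```python
from dataclasses import dataclass


@dataclass(frozen=True)
class Assessment:
    """Hypothetical holder for one system's role and tier."""
    role: str
    tier: str


# Keyed by system, never by company. The tiers are made up for illustration.
inventory = {
    "System A": Assessment(role="provider", tier="high_risk"),
    "System B": Assessment(role="deployer", tier="limited"),
    "System C": Assessment(role="importer", tier="minimal"),
}


def roles_held(inv):
    """Hypothetical helper: every distinct role across systems, sorted."""
    return sorted({assessment.role for assessment in inv.values()})


print(roles_held(inventory))  # ['deployer', 'importer', 'provider']
```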

## What to do

1. **Read the config.** Read
   `~/.claude/plugins/config/claude-for-legal/ai-governance-legal/CLAUDE.md`.
   If it doesn't exist or still has `[PLACEHOLDER]` markers, direct the user
   to `/ai-governance-legal:cold-start-interview` first.

2. **Read the inventory.** The inventory lives at
   `~/.claude/plugins/config/claude-for-legal/ai-governance-legal/ai-systems.yaml`.
   If it doesn't exist, create it with an empty `systems:` list when the
   first `add` runs.

3. **Dispatch on the argument:**

   - No argument, or `list` → show the inventory table (see **List format** below).
   - `add` → run the **Add** flow.
   - `edit <id>` → show the current record, ask what to change, update one
     field, confirm, write.
   - `classify <id>` → run the **Classification walk-through** on an
     existing record, updating `role`, `tier`, `role_basis`, and `tier_basis`.
   - `show <id>` → show the full record.

4. **On list, offer the dashboard:**
   "Want the full dashboard? Filter by status / tier / EU nexus / owner.
   Say the word."

5. **Close every action with a hook into the lawyer's work.**
   After any write, say:
   > Recorded. When you're ready to walk through obligations for this
   > system, just ask — I'll do it in-conversation and flag where the AI
   > Act article mapping needs your verification. I don't derive
   > obligations from a table because the mapping is complex and changing.
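
Steps 1 and 3 can be sketched as two small checks: the config gate and the
argument dispatch. The path and the action names come from the steps; the
function names are hypothetical.

```python
from pathlib import Path

CONFIG = Path(
    "~/.claude/plugins/config/claude-for-legal/ai-governance-legal/CLAUDE.md"
)
NEEDS_ID = {"edit", "classify", "show"}


def config_ready(config_path):
    """Hypothetical helper: the config exists and has no placeholder left."""
    path = config_path.expanduser()
    if not path.is_file():
        return False
    # Matches both `[PLACEHOLDER]` and `[PLACEHOLDER — ...]` markers.
    return "[PLACEHOLDER" not in path.read_text(encoding="utf-8")


def parse_argument(raw):
    """Hypothetical helper: return (action, system id or None)."""
    parts = raw.split()
    if not parts:
        return ("list", None)  # no argument behaves like `list`
    action, rest = parts[0], parts[1:]
    if action in {"list", "add"} and not rest:
        return (action, None)
    if action in NEEDS_ID and len(rest) == 1:
        return (action, rest[0])
    raise ValueError(f"unrecognized argument: {raw!r}")


print(parse_argument(""))                  # ('list', None)
print(parse_argument("classify sys-001"))  # ('classify', 'sys-001')
```

When `config_ready(CONFIG)` is false, stop and send the user to the
cold-start interview before dispatching anything.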

## List format

Render as a compact table:

| ID | Name | Owner | Status | EU nexus | Role | Tier | Next review |
|----|------|-------|--------|----------|------|------|-------------|
| sys-001 | Resume screening | HR / Jamie | in_production | yes | deployer | high_risk | 2026-08-01 |
| sys-002 | Email drafting assistant | IT / Priya | in_production | no | deployer | limited | 2026-12-01 |

Under the table, show counts by tier and a line: "N systems flagged for
review within 30 days."
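
One way to compute those two summaries, using the two sample rows. The
helper `summarize` and the reference date are hypothetical.

```python
from collections import Counter
from datetime import date, timedelta


def summarize(systems, today, window_days=30):
    """Hypothetical helper: return (counts by tier, reviews due in window)."""
    # Classification can be deferred, so a record may have no tier yet.
    counts = Counter(s["tier"] for s in systems if s.get("tier"))
    cutoff = today + timedelta(days=window_days)
    due = sum(
        1
        for s in systems
        if s.get("next_review")
        and today <= date.fromisoformat(s["next_review"]) <= cutoff
    )
    return dict(counts), due


systems = [
    {"id": "sys-001", "tier": "high_risk", "next_review": "2026-08-01"},
    {"id": "sys-002", "tier": "limited", "next_review": "2026-12-01"},
]

# Hypothetical reference date; the window then closes on 2026-08-14.
counts, due = summarize(systems, today=date(2026, 7, 15))
print(counts)  # {'high_risk': 1, 'limited': 1}
print(due)     # 1
```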

## Add flow (interview)

Ask for one field at a time (or accept a paste). The required fields are
`name`, `owner`, `description`, `status`, and `eu_nexus`. The rest can be
deferred. Say so explicitly: "you can come back to classification with
`/ai-governance-legal:ai-inventory classify <id>`."

1. **Name.** Short label for the system.
2. **Owner.** Person or team accountable for it day-to-day.
3. **Description.** One or two sentences. What does it do, and against
   what data?
4. **Status.** `planned | in_development | in_production | deprecated`.
5. **EU nexus.** Is the system deployed in the EU/EEA, offered to users in
   the EU/EEA, or used to produce outputs that affect people in the
   EU/EEA? If any of these is true, record `eu_nexus: true`; EU AI Act
   analysis applies.
6. **Proceed to classification?** Offer to run the walk-through now, or
   skip and come back later.

Assign an ID: `sys-NNN` where NNN is the next integer in the file.
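
A sketch of the mechanical parts of the add flow: the required-field check,
the EU nexus test, and ID assignment. The field names come from this
section; the function and parameter names are hypothetical.

```python
import re

REQUIRED = ("name", "owner", "description", "status", "eu_nexus")


def missing_fields(draft):
    """Hypothetical helper: required fields still unanswered."""
    # False is a valid answer for eu_nexus, so plain truthiness won't do.
    return [field for field in REQUIRED if draft.get(field) in (None, "")]


def has_eu_nexus(deployed, offered, outputs_affect_people):
    """Hypothetical helper: any one of the three conditions is enough."""
    return deployed or offered or outputs_affect_people


def next_id(systems):
    """Hypothetical helper: highest existing number plus one, zero-padded."""
    numbers = []
    for system in systems:
        match = re.fullmatch(r"sys-(\d+)", system["id"])
        if match:
            numbers.append(int(match.group(1)))
    following = max(numbers, default=0) + 1
    return f"sys-{following:03d}"


print(next_id([]))                                      # sys-001
print(next_id([{"id": "sys-001"}, {"id": "sys-002"}]))  # sys-003
```

Counting records instead of taking the maximum would collide with an
existing ID as soon as an entry is removed from the middle of the file.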

## Classification walk-through

The walk-through produces `role`, `role_basis`, `tier`, and `tier_basis`.
Both bases are tagged `[verify against current AI Act text]`. The tag is
not a hedge: the article mapping is complex and the AI Act is still
phasing in. The lawyer owns verification.

### Step 1: Role

> **Who does what to this system?**

Options, with the distinguishing test:

- **Provider** — you develop it (or have it developed) and place it on the
  EU market or put it into service under your own name or trademark.
- **Deployer** — you use it under your own authority, not for personal
  non-professional use. (Most common inside companies.)
- **Importer** — you bring an AI system into the EU from a provider
  established outside the EU.
- **Distributor** — you make an AI system available on the EU market
  without being the provider or importer.
- **Authorized representative** — you act on behalf of a non-EU provider
  and are established in the EU.
- **Product manufacturer** — you put a general-purpose AI system (or
  another AI system) into a product under your own name/trademark. Treated
  as provider for the product.

**Dual-role flag.** If the user substantially modifies a vendor system
(fine-tunes on their own data, changes the intended purpose, rebrands),
they may become a **provider** of the modified system even if they started
as a deployer. Call this out when they describe any modification beyond
configuration. `[verify against current AI Act text — Article 25, provider
obligations and substantial modification]`

Write the role. Write `role_basis` in one sentence, tagged
`[verify against current AI Act text]`.
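
A minimal sketch of how this step might be recorded once the user has
chosen a role. It raises the dual-role flag but leaves the role untouched,
since that call belongs to the lawyer. The role values match the record
format; `record_role` and the change labels (`configuration`,
`fine_tuning`) are hypothetical.

```python
VERIFY = "[verify against current AI Act text]"
ROLES = {
    "provider", "deployer", "importer",
    "distributor", "authorized_rep", "product_manufacturer",
}


def record_role(role, basis, changes=()):
    """Hypothetical helper: return (fields to write, dual-role flag)."""
    if role not in ROLES:
        raise ValueError(f"unknown role: {role!r}")
    # Any change other than configuration raises the flag.
    dual_role = any(c != "configuration" for c in changes)
    return {"role": role, "role_basis": f"{basis} {VERIFY}"}, dual_role


# Hypothetical change labels, as reported by the user.
fields, flagged = record_role(
    "deployer",
    "We license from VendorX and deploy internally",
    changes=["configuration", "fine_tuning"],
)
print(fields["role"], flagged)  # deployer True
```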

### Step 2: Tier

> **What does the system do, and does the use case fall into a regulated
> category?**

Check in order:

**A. Article 5 prohibited practices.** `[verify against current AI Act
text — Article 5]`

Summaries, not definitive text:
- Subliminal or deceptive techniques materially distorting behavior
- Exploiting vulnerabilities (age, disability, socio-economic status) to
  materially distort behavior
- Social scoring by public authorities leading to detrimental treatment
- Real-time remote biometric ID in publicly accessible spaces for law
  enforcement (narrow exceptions)
- Biometric categorization inferring race, political opinions, union
  membership, religious or philosophical beliefs, sex life, or sexual
  orientation
- Emotion recognition in the workplace or education (medical and safety
  exceptions)
- Facial image database scraping from the internet or CCTV
- Predictive policing based solely on personality traits

If matched → tier is `prohibited`. Flag the use case as a stop and route it
to the governance team's prohibited-practice workflow.

**B. Annex III high-risk areas.** `[verify against current AI Act text —
Annex III]`

Summaries:
1. Biometric identification and categorization
2. Critical infrastructure (digital infrastructure, road traffic, supply of
   water / gas / heating / electricity)
3. Education and vocational training (access, evaluation, proctoring,
   monitoring prohibited behavior)
4. Employment, worker management, self-employment access — recruitment,
   selection, promotion, termination, task allocation, monitoring, performance
5. Essential private and public services (public benefits, credit scoring
   for individuals, risk assessment and pricing for life/health insurance,
   emergency dispatch)
6. Law enforcement (risk assessment, polygraphs, deepfake detection,
   reliability of evidence, profiling)
7. Migration, asylum, border control (risk assessment, travel document
   verification, examination of applications)
8. Administration of justice and democratic processes (research and
   interpretation, influencing elections)

If matched → tier is `high_risk`. Note the Annex III area and subsection.

**C. GPAI.** `[verify against current AI Act text — Article 51 and
surrounding]`

- **GPAI:** model trained on broad data at scale, designed for generality,
  capable of competently performing a wide range of distinct tasks.
- **GPAI + systemic risk:** cumulative compute > 10^25 FLOPs, or designated
  by the Commission.
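
A rough way to sanity-check the compute threshold. The 10^25 figure is the
one stated here; the estimate of 6 FLOPs per parameter per training token
is a common rule of thumb for dense transformer models, assumed here and
not part of the Act's text. The model size, token counts, and function
names are hypothetical. `[verify against current AI Act text]`

```python
THRESHOLD_FLOPS = 10**25


def estimate_flops(parameters, tokens):
    """Hypothetical helper. Assumption: about 6 FLOPs per parameter per token."""
    return 6 * parameters * tokens


def exceeds_threshold(runs):
    """Hypothetical helper: sum every training run, then compare."""
    total = sum(estimate_flops(params, tokens) for params, tokens in runs)
    return total > THRESHOLD_FLOPS


# Hypothetical 70-billion-parameter model trained in two runs.
first_run = (70 * 10**9, 15 * 10**12)   # 6.3e24 FLOPs
second_run = (70 * 10**9, 10 * 10**12)  # 4.2e24 FLOPs

print(exceeds_threshold([first_run]))              # False
print(exceeds_threshold([first_run, second_run]))  # True
```

Neither run crosses the line alone, but the cumulative total does. A
`False` result does not rule out designation by the Commission.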

**D. Limited risk.** Chatbots interacting with natural persons, deepfakes,
emotion recognition and biometric categorization systems outside Article 5
scope — transparency obligations apply.

**E. Minimal risk.** Everything else.

Write the tier. Write `tier_basis` in one sentence, citing the article or
Annex entry that matched, tagged `[verify against current AI Act text]`.
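
The A to E ordering can be sketched as a first-match scan over answers the
user has already confirmed in the walk-through; nothing is inferred from
the system description. `pick_tier` and the answer format are hypothetical.
The sketch assumes the first match wins and that `gpai_systemic` is checked
before `gpai`.

```python
VERIFY = "[verify against current AI Act text]"

# A, B, C (assumption: systemic first), D. Step E is the fallback.
ORDER = ("prohibited", "high_risk", "gpai_systemic", "gpai", "limited")


def pick_tier(answers):
    """Hypothetical helper: return (tier, tier_basis).

    `answers` maps each tier in ORDER to the confirmed basis sentence,
    or to None when the user confirmed that it does not apply.
    """
    for tier in ORDER:
        if tier not in answers:
            # An unasked question must not fall through to a lower tier.
            raise ValueError(f"ask the user about {tier!r} first")
        if answers[tier]:
            return tier, f"{answers[tier]} {VERIFY}"
    return "minimal", f"No match in checks A through D {VERIFY}"


tier, basis = pick_tier({
    "prohibited": None,
    "high_risk": "Annex III(4)(a): employment, recruitment selection",
})
print(tier)  # high_risk
```

A single `tier` value keeps only the first match, so mention any later
match (for example, transparency duties on a high-risk system) when
obligations are discussed in conversation.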

### Step 3: Recommendations

Offer three next steps:
1. "Want me to walk through obligations for this system? I'll do it in
   conversation — I don't derive them from a table."
2. "Want to run `/ai-governance-legal:aia-generation` to produce a full
   impact assessment?"
3. "Want to set a next review date? I'll add it to the inventory."

## Record format

```yaml
systems:
  - id: sys-001
    name: "Resume screening tool"
    owner: "HR / Jamie"
    description: "Filters inbound CVs against job criteria"
    status: in_production          # planned | in_development | in_production | deprecated
    eu_nexus: true                 # deployed, offered, or affects people in the EU/EEA
    role: deployer                 # provider | deployer | importer | distributor | authorized_rep | product_manufacturer
    role_basis: "We license from VendorX and deploy internally [verify against current AI Act text]"
    tier: high_risk                # prohibited | high_risk | limited | minimal | gpai | gpai_systemic
    tier_basis: "Annex III(4)(a) — employment, recruitment selection [verify against current AI Act text]"
    obligations_assessed: false
    obligations_note: "To assess: as deployer of a high-risk system — human oversight, input data quality, monitoring, record-keeping, informing workers, FRIA if public body/service — see Article 26 [verify against current AI Act text]"
    next_review: "2026-08-01"
    review_trigger: "on substantial modification or annually"
    created: "2026-05-11"
    updated: "2026-05-11"
```
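
A sketch of a pre-write check for one record, after the YAML has been
loaded into a dictionary. The allowed values come from the comments in the
record; `validate` and its messages are hypothetical. It assumes deferred
fields are simply absent and that dates stay quoted strings, as in the
sample.

```python
from datetime import date

VERIFY = "[verify against current AI Act text]"
ENUMS = {
    "status": {"planned", "in_development", "in_production", "deprecated"},
    "role": {"provider", "deployer", "importer", "distributor",
             "authorized_rep", "product_manufacturer"},
    "tier": {"prohibited", "high_risk", "limited", "minimal",
             "gpai", "gpai_systemic"},
}


def validate(record):
    """Hypothetical helper: list the problems found (empty means none)."""
    problems = []
    # Assumption: deferred fields are absent, so only present ones are checked.
    for field, allowed in ENUMS.items():
        if field in record and record[field] not in allowed:
            problems.append(f"{field}: unknown value")
    if not isinstance(record.get("eu_nexus"), bool):
        problems.append("eu_nexus: must be true or false")
    # A role or tier needs a basis that still carries the verify tag.
    for field in ("role", "tier"):
        if field in record and VERIFY not in record.get(f"{field}_basis", ""):
            problems.append(f"{field}_basis: missing verify tag")
    # Assumption: dates are ISO strings (quoted in the YAML).
    for field in ("next_review", "created", "updated"):
        if field in record:
            try:
                date.fromisoformat(record[field])
            except (TypeError, ValueError):
                problems.append(f"{field}: not an ISO date string")
    return problems


draft = {"status": "in_production", "eu_nexus": True, "tier": "high_risk"}
print(validate(draft))  # ['tier_basis: missing verify tag']
```

The check covers shape only. It says nothing about whether the role or
tier is legally correct.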

## Why this skill does NOT auto-derive obligations

The inventory stores role, tier, and the basis for each. It does NOT
contain a hardcoded role × tier → obligations table.

When the user asks "what are my obligations for System X?", the skill
does the analysis **in conversation**, tagged `[verify]`, and routes to
`/ai-governance-legal:aia-generation` for the formal impact assessment
if needed.

This is deliberate:
- Article mapping is complex and the AI Act is phasing in through 2027.
- Confident-and-wrong on a compliance obligation ends up in a board memo.
- The inventory is a registry for the lawyer. The lawyer owns the
  obligation analysis.

## Guardrails

- **Never classify silently.** The classification walk-through must be
  visible; do not auto-classify from a system description.
- **`[verify]` tags stay.** They are not hedging — they are the point.
  Do not strip them in outputs.
- **Flag substantial modification.** Whenever a system is modified beyond
  configuration, prompt the user to re-run
  `/ai-governance-legal:ai-inventory classify <id>`, because modification
  can change the role.
- **Don't declare obligations from a table.** If asked, do the analysis
  in conversation and route to `/ai-governance-legal:aia-generation` for
  anything that needs a formal record.
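
Two of these guardrails (tags stay, modification is flagged) can be
sketched as a guard around a one-field edit. `apply_edit`, its
`beyond_configuration` parameter, and the dates are hypothetical.

```python
def apply_edit(record, field, value, today, beyond_configuration=False):
    """Hypothetical helper: return (updated copy, prompt or None)."""
    # Refuse an edit that would strip a verify tag from the field.
    if "[verify" in str(record.get(field, "")) and "[verify" not in str(value):
        raise ValueError(f"{field}: edit would drop the verify tag")
    updated = {**record, field: value, "updated": today}
    prompt = None
    # Role and tier are not changed here.
    if beyond_configuration:
        prompt = f"/ai-governance-legal:ai-inventory classify {record['id']}"
    return updated, prompt


record = {"id": "sys-001", "role": "deployer", "updated": "2026-05-11"}
updated, prompt = apply_edit(
    record,
    "description",
    "Filters inbound CVs; fine-tuned on internal data",
    today="2026-06-01",  # hypothetical date
    beyond_configuration=True,
)
print(prompt)  # /ai-governance-legal:ai-inventory classify sys-001
```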
