---
name: aia-generation
description: >
  Run an AI impact assessment — structured intake, risk analysis, regulatory
  classification per regime in scope, policy consistency diff, and recommendation
  with conditions. Uses the house-style structure learned from the seed impact
  assessment in `~/.claude/plugins/config/claude-for-legal/ai-governance-legal/CLAUDE.md`.
  Use when user says "impact assessment for", "assess this AI use case", "run an
  AIA", "generate an AIA", "we need to document this AI system", "AI risk
  assessment for X", or follows a conditional triage result.
argument-hint: "[describe the use case or system, or pass a triage result]"
---

# /aia-generation

1. Read `~/.claude/plugins/config/claude-for-legal/ai-governance-legal/CLAUDE.md`. Confirm the impact assessment house style is populated.
2. Determine the risk track (fast or full) from the governance tier and use case characteristics, using the framework below.
3. Run intake as a conversation, not a form.
4. Classify the system under each regime in the footprint: research the tier, prohibited-practice exposure, and applicable obligations; cite primary sources.
5. Write the assessment in house style (from the seed doc, or the default if none was captured).
6. Diff the assessment against the AI policy commitments in `~/.claude/plugins/config/claude-for-legal/ai-governance-legal/CLAUDE.md`.
7. Output the assessment doc, the conditions list, and handoff flags (privacy PIA and vendor review, if needed).

```
/ai-governance-legal:aia-generation "AI résumé screening for HR"
```

---

## Matter context

Check `## Matter workspaces` in the practice-level CLAUDE.md. If `Enabled` is `✗` (the default for in-house users), skip the rest of this paragraph: skills use practice-level context and the matter machinery stays invisible. If matter workspaces are enabled and there is no active matter, ask: "Which matter is this for? Run `/ai-governance-legal:matter-workspace switch <slug>` or say `practice-level`." Load the active matter's `matter.md` for matter-specific context and overrides. Write outputs to the matter folder at `~/.claude/plugins/config/claude-for-legal/ai-governance-legal/matters/<matter-slug>/`. Never read another matter's files unless `Cross-matter context` is `on`.
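
A minimal sketch of this routing logic, assuming the two settings have already been read from CLAUDE.md as booleans. The function names `matter_folder` and `may_read` are hypothetical and not part of the plugin; only the path and the branch conditions come from the rules above.

```python
from pathlib import PurePosixPath
from typing import Optional

# Practice-level root from the skill text; "~" is left unexpanded here.
ROOT = PurePosixPath("~/.claude/plugins/config/claude-for-legal/ai-governance-legal")


def matter_folder(enabled: bool, active_slug: Optional[str]) -> Optional[PurePosixPath]:
    """Hypothetical helper: matter output folder, or None for practice-level context."""
    if not enabled:
        return None  # matter machinery stays invisible
    if active_slug is None:
        # Enabled but nothing active: stop and ask rather than guess a matter.
        raise LookupError("Which matter is this for?")
    if active_slug == "practice-level":
        return None  # the user opted out of a matter for this run
    return ROOT / "matters" / active_slug


def may_read(target_slug: str, active_slug: str, cross_matter_on: bool) -> bool:
    """Hypothetical helper: another matter's files are readable only if cross-matter is on."""
    return target_slug == active_slug or cross_matter_on
```

Raising on a missing matter, rather than falling back to practice level, keeps one matter's output from landing in the wrong folder.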

---

## Purpose

An AI impact assessment is a documented decision, not a form. It answers five
questions: what this AI system does, how it reaches its outputs, who is affected
if it's wrong, what oversight exists, and whether it's okay to deploy. This skill
structures that conversation and writes the output in this team's format, learned
from the seed impact assessment during cold-start.

An AI impact assessment is not the same as a PIA. A PIA asks whether personal data
is handled lawfully. An AIA asks whether the AI system is designed and deployed
responsibly. They often need to happen in parallel; they're not substitutes.

## Load house style

Read `~/.claude/plugins/config/claude-for-legal/ai-governance-legal/CLAUDE.md` → `## Impact assessment house style`. That section covers:
- What triggers an impact assessment at this company
- The structure template extracted from the seed assessment
- Typical depth
- Who signs off

If the seed structure is in `~/.claude/plugins/config/claude-for-legal/ai-governance-legal/CLAUDE.md`, **use it**, so that this assessment
looks like the other assessments this team produces.

**Jurisdictional scope.** This assessment applies the regulatory regimes listed in `## Regulatory footprint` in `~/.claude/plugins/config/claude-for-legal/ai-governance-legal/CLAUDE.md`. AI legal rules, risk classifications, and deployment obligations vary materially by jurisdiction and are moving fast. If this system is (or will be) deployed outside that footprint, or if a choice-of-law question is in play, this analysis may not apply as written — re-run or expand the footprint.

---

## Step 0: Is an impact assessment needed?

Check the trigger criteria in `~/.claude/plugins/config/claude-for-legal/ai-governance-legal/CLAUDE.md`.

**Also check these regardless:**
- Does this AI make or materially influence a decision affecting a person (employment,
  credit, access, pricing, content moderation)?
- Does this AI process personal data about individuals?
- Is this a customer-facing AI system rather than purely internal?
- Does this AI use a third-party model where the company is the deployer?
- Is the use case in the elevated or high governance tier per `~/.claude/plugins/config/claude-for-legal/ai-governance-legal/CLAUDE.md`?

If none of the above applies and the house trigger isn't met, say:
> "Doesn't look like this needs a full impact assessment. Here's a one-paragraph
> record for the file explaining why — in case anyone asks later."
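
The screening above reduces to a logical OR. A minimal sketch, assuming each question has been answered yes or no and that a single yes is enough to proceed; the `Screen` fields and `step_zero` are hypothetical names.

```python
from dataclasses import astuple, dataclass


@dataclass
class Screen:
    """Hypothetical record of the five 'check regardless' questions."""
    influences_decision_about_person: bool = False
    processes_personal_data: bool = False
    customer_facing: bool = False
    deploys_third_party_model: bool = False
    elevated_or_high_tier: bool = False


def step_zero(screen: Screen, house_trigger_met: bool) -> str:
    """Return the next action for Step 0."""
    # Assumption: any single yes, or the house trigger, calls for an assessment.
    if house_trigger_met or any(astuple(screen)):
        return "run assessment"
    # Even a "no" is documented, in case anyone asks later.
    return "one-paragraph record"
```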

---

## Step 1: Risk track

Before intake, determine which track to run. The tier definitions and the fast-track criteria come from `~/.claude/plugins/config/claude-for-legal/ai-governance-legal/CLAUDE.md` (`## Use case registry` and `## Governance tiers`), not from any hardcoded regime-specific framework.

Research the applicable risk classification framework for each regime in the user's regulatory footprint. Many regimes distinguish by risk tier, affected population, and how consequential the decision is; find the specific criteria for each. Most regimes treat employee data as personal data and employee monitoring as consequential, so don't assume internal-only systems are out of scope.

> **No silent supplement.** If a research query to the configured legal research tool (Westlaw, EUR-Lex, regulator sites, or firm platform) returns few or no results for a regime's risk tiers or triggers, report what was found and stop. Do NOT fill the gap from web search or model knowledge without asking. Say: "The search returned [N] results from [tool]. Coverage appears thin for [regime / topic]. Options: (1) broaden the search query, (2) try a different research tool, (3) search the web — results will be tagged `[web search — verify]` and should be checked against the issuing authority before relying, or (4) flag as unverified and stop. Which would you like?" A lawyer decides whether to accept lower-confidence sources.
>
> **Source attribution tiering.** Tag every citation in the AIA — regulatory text, delegated acts, guidance, standards — with its source. For model-knowledge citations, use one of three tiers rather than a single blanket "verify" tag:
>
> - `[settled]` — stable, well-known statutory and regulatory references unlikely to have changed (e.g., GDPR Art. 22 as a concept, the existence of Regulation (EU) 2024/1689 as the EU AI Act). Still verify before certifying, but lower priority.
> - `[verify]` — model-knowledge citations that are real but should be verified: specific delegated / implementing acts, regulator guidance, NYC DCWP rules, Colorado AI Act provisions, harmonized standards, effective dates, EEOC guidance, and anything post-2023.
> - `[verify-pinpoint]` — pinpoint citations (specific EU AI Act article numbers, annex references, Colorado AI Act subsections, NYC LL 144 rule sections, sub-paragraph letters) carry the highest fabrication risk and should ALWAYS be verified against a primary source. EU AI Act article numbers in particular shifted during consolidation; every pinpoint cite to the Act should be verified against the Official Journal text.
>
> Tool-retrieved citations keep their source tag (`[Westlaw]`, `[EUR-Lex]`, `[regulator site]`, or the MCP tool name); web-search citations remain `[web search — verify]`; user-supplied citations remain `[user provided]`. The tiering surfaces the real verification work — a reader who verifies everything verifies nothing. Never strip or collapse the tags.
>
> **For non-lawyer users, uncertain dates go in a confirm-list, not inline.** A `[verify]` tag on "effective February 1, 2026" reads as "effective February 1, 2026" to a CISO who doesn't know what `[verify]` means. Read `## Who's using this` in `~/.claude/plugins/config/claude-for-legal/ai-governance-legal/CLAUDE.md`. If Role is **Non-lawyer** and a date, deadline, phase-in, threshold, or effective-date assertion is uncertain (would carry `[verify]` or `[verify-pinpoint]` if inline), replace the inline assertion with "effective date: confirm with counsel" (or "threshold: confirm with counsel", etc.) and collect all uncertain assertions in a final AIA section titled:
>
> > **Things I'm not certain about — ask your attorney to confirm before relying on this:**
>
> List each uncertain item there with (1) what I said, (2) what I'm uncertain about, (3) why it matters to the assessment. This prevents a non-lawyer reader from mistaking a flagged best-guess for a checked fact. Lawyer-role users get the inline `[verify]` treatment — they know what the tag means.
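
A minimal sketch of the role-based routing for uncertain dates and thresholds, assuming each assertion already carries its source tag. `Assertion`, `route`, and the `kind` labels are hypothetical; the tags and the "confirm with counsel" wording come from the rules above.

```python
from dataclasses import dataclass

UNCERTAIN_TAGS = {"[verify]", "[verify-pinpoint]"}
# Hypothetical labels for the assertion types the non-lawyer rule covers.
DATE_LIKE = {"date", "deadline", "phase-in", "threshold", "effective date"}


@dataclass
class Assertion:
    """Hypothetical record of one cited statement in the AIA."""
    kind: str
    text: str
    tag: str
    doubt: str = ""  # what is uncertain
    why: str = ""    # why it matters to the assessment


def route(assertions: list[Assertion], role: str) -> tuple[list[str], list[tuple[str, str, str]]]:
    """Return (inline text, confirm-list entries)."""
    inline, confirm = [], []
    for a in assertions:
        if role == "Non-lawyer" and a.kind in DATE_LIKE and a.tag in UNCERTAIN_TAGS:
            # Keep the best guess out of the body and move it to the confirm-list.
            inline.append(f"{a.kind}: confirm with counsel")
            confirm.append((a.text, a.doubt, a.why))
        else:
            # Every other case stays inline with its tag intact.
            inline.append(f"{a.text} {a.tag}")
    return inline, confirm
```

Tool-retrieved tags such as `[EUR-Lex]` never match `UNCERTAIN_TAGS`, so those citations stay inline for either role.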

**Fast track vs. full assessment:** `~/.claude/plugins/config/claude-for-legal/ai-governance-legal/CLAUDE.md` defines what qualifies for abbreviated treatment. If it doesn't define fast-track criteria, default to the full assessment and ask the user which criteria to capture for next time.

If in doubt, run the full assessment. A fast track that turns out to be wrong
is worse than a thorough assessment on something low-risk.
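
One way to express the default-to-full rule, as a sketch. The practice profile defines what qualifies for the fast track; `choose_track` and its parameter names are hypothetical.

```python
from typing import Optional


def choose_track(criteria_defined: bool, qualifies: Optional[bool]) -> tuple[str, bool]:
    """Hypothetical helper: return (track, ask_user_for_criteria).

    `qualifies` is True (the use case meets the house fast-track criteria),
    False (it does not), or None (in doubt).
    """
    if not criteria_defined:
        # No criteria defined: run full and ask what to capture for next time.
        return "Full assessment", True
    # If in doubt (None), run the full assessment.
    if qualifies is True:
        return "Fast track", False
    return "Full assessment", False
```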

---

## Step 2: Intake

Before writing anything, get answers to these questions. Ask them in conversation;
this is not a form to send out.

### The system

- What does the AI do? Describe it in plain language, not marketing copy.
- Which model or vendor is powering it? Fine-tuned or off-the-shelf?
- Where does it sit in the workflow — is it assistive (human reviews output),
  augmentative (human can override but usually doesn't), or automated (no human
  in the loop)?
- What's the output — generated text, a score, a classification, a recommendation,
  an action?

### Who's affected

- Who does the AI's output act on — employees, customers, third parties?
- If the AI produces an error (false positive, false negative, hallucination), who
  bears the harm and what's the worst realistic case?
- Are any vulnerable groups disproportionately in scope — minors, job applicants,
  people in financial distress, patients?

### Inputs and data

- What data does the AI take in?
- Does it take in personal data? Whose?
- Was the model trained on data from this company, or is it a foundation model
  with no company-specific training?
- Where does input data go — does it leave the perimeter to a third-party model
  API?

### Decisions and oversight

- Does the AI output trigger an action automatically, or does a human decide what
  to do with the output?
- If there's human review, how often does the human actually change the AI's output?
  (If the answer is "rarely," the human is likely rubber-stamping, not reviewing.)
- Is there an appeals or correction process for people affected by the AI's outputs?
- Who is accountable for the AI system's outputs — is there a named owner?
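
If review logs exist, "how often" can be put as an override rate (outputs changed divided by outputs reviewed). A rough sketch: the 5% cutoff is a hypothetical placeholder, not a legal or house standard, and `human_in_loop` is an illustrative name. The labels mirror the `Human in the loop` field in the default template.

```python
# Hypothetical cutoff for "rarely"; replace with whatever the team considers meaningful.
RARELY = 0.05


def human_in_loop(reviewed: int, changed: int) -> str:
    """Label oversight from counts of outputs reviewed and outputs changed."""
    if reviewed == 0:
        return "No"  # no human step observed
    if changed / reviewed < RARELY:
        return "Nominally (rubber-stamp risk)"
    # Assumption: every output passes through review; sampled review needs its own note.
    return "Always"
```

For instance, 6 changes across 400 reviews is a 1.5% override rate, which falls under the placeholder cutoff.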

### Accuracy and failure

- What's the known or estimated error rate? What testing has been done?
- What happens when the AI is wrong — is the error surfaced, logged, corrected?
- Has bias testing been done? Against what demographic groups?

### Deployment stage and scale

Ask:
- **Stage:** "Is this system (a) proposed and not yet built, (b) in pilot, (c) live in production, or (d) live and scaled?"
- **Scale:** "Roughly how many individuals are affected per [month/year]? How long has it been running?"
- **History:** "Has it been assessed before? Has it produced decisions that were challenged, appealed, or reversed?"

Stage changes the assessment. A proposed system gets a design review (can we build it safely?). A pilot gets a design review plus a "before you scale" gate. A live system gets a retrospective impact check (has it caused harm?) AND a go-forward review. A live-and-scaled system gets all of the above plus a remediation plan if issues are found, because it can't simply be switched off.
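
The stage-to-review mapping can be sketched as a lookup. It assumes "all of the above" is read literally, as every review listed for the earlier stages; the stage keys and `reviews_for` are hypothetical names.

```python
REVIEWS = {
    "proposed": ["design review"],
    "pilot": ["design review", "before-you-scale gate"],
    "live": ["retrospective impact check", "go-forward review"],
}
# Assumption: "all of the above" is the union of the earlier stages, order preserved.
REVIEWS["scaled"] = list(
    dict.fromkeys(item for stage in ("proposed", "pilot", "live") for item in REVIEWS[stage])
)


def reviews_for(stage: str, issues_found: bool = False) -> list[str]:
    """Hypothetical helper: review components for a deployment stage."""
    components = list(REVIEWS[stage])  # copy so the table is not mutated
    if stage == "scaled" and issues_found:
        components.append("remediation plan")
    return components
```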

---

## Step 3: Regulatory classification

**Step 3 pre-check — footprint freshness.** Before iterating over the captured `## Regulatory footprint`, compare the use case's affected population and decision type (from Step 2) against the footprint as written. The footprint was set at cold-start, based on the company's operating posture at that moment. If the use case introduces an affected population (e.g., children, employees in a new state, EU data subjects) or a decision type (e.g., hiring, creditworthiness, health diagnosis, law enforcement, critical infrastructure) that the footprint does not contemplate, **re-derive the applicable regimes rather than iterating over the stale list.**

Say to the user:

> "The practice profile's regulatory footprint was set for [affected populations / decision types captured at cold-start]. This use case affects **[new population or decision type — e.g., employees in Colorado, minors under 13, credit decisions, biometric identification]**, which is not in the captured footprint. I'm going to re-derive the applicable regimes from the company's operating jurisdictions ([list from `## Company profile`]) and this use case's decision type ([Y]), rather than use the stale footprint. If this use case is representative of work you expect to see more of, update `## Regulatory footprint` at the end of this run so the next AIA doesn't have to re-derive."

A common failure mode: the footprint lists EU AI Act + GDPR + NYC Local Law 144, and the use case is a hiring system being deployed in Illinois and Colorado. The footprint has no Illinois or Colorado entry, so iterating over it silently misses the Illinois Artificial Intelligence Video Interview Act (IL AIVIA), the Colorado AI Act's deployer obligations, and the Illinois Biometric Information Privacy Act (BIPA) implications of any biometric component. Re-derive.

A second failure mode: the footprint was set before a now-relevant regime existed or took effect. If re-derivation surfaces a regime not in the footprint, flag it in the output's recommendation section, cite the authority, and recommend updating the footprint.
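
The freshness pre-check amounts to a set difference. A minimal sketch, assuming populations and decision types have been normalized to short labels; the helper names and labels are hypothetical, and the re-derivation itself is legal research that this code does not perform.

```python
def footprint_gaps(captured: dict[str, set[str]], use_case: dict[str, set[str]]) -> set[str]:
    """Hypothetical helper: populations or decision types the footprint does not contemplate."""
    gaps: set[str] = set()
    for key in ("populations", "decisions"):
        gaps |= use_case[key] - captured[key]
    return gaps  # non-empty means: re-derive


def regimes_to_research(footprint: list[str], applies: set[str], rederived: list[str]) -> tuple[list[str], list[str]]:
    """Hypothetical helper: return (all regimes to research, regimes to flag as new)."""
    applicable = [r for r in footprint if r in applies]
    new = [r for r in rederived if r not in footprint]
    return applicable + new, new


# Illustrative labels for the Illinois and Colorado hiring example.
captured = {"populations": {"EU data subjects", "NYC candidates"}, "decisions": {"hiring"}}
use_case = {"populations": {"IL candidates", "CO candidates"}, "decisions": {"hiring"}}
gaps = footprint_gaps(captured, use_case)

research, flag = regimes_to_research(
    ["EU AI Act", "GDPR", "NYC Local Law 144"],
    set(),  # footprint regimes that apply to this system; supplied by research, not computed
    ["IL AIVIA", "Colorado AI Act", "BIPA"],  # supplied by research, not computed
)
```

Here the decision type (hiring) is already covered, so only the new populations trigger re-derivation.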

For each regime in `~/.claude/plugins/config/claude-for-legal/ai-governance-legal/CLAUDE.md` → `## Regulatory footprint` that applies to this system — **plus any regime surfaced by the re-derivation above** — research the currently operative risk classification framework and determine where the system lands.

Research tasks:
- What is the regime's own tier taxonomy (e.g., prohibited / high-risk / limited / minimal, or the regime's equivalent)?
- What are the criteria for each tier? Cite primary sources with pinpoint references.
- Which tier does this system fall into given its function, affected parties, and decision consequentiality?
- Are there prohibited practices the system might touch? Treat any possible match as critical — flag immediately.
- Are there transparency obligations that apply regardless of tier (disclosure that a user is interacting with AI, labeling of AI-generated content, notice to people subject to automated decisions)?
- If the company is a builder providing a general-purpose or foundation model, what provider-level obligations apply (technical documentation, training data transparency, copyright compliance, systemic-risk testing)?
- **Does any regime in the footprint require a separate fundamental-rights impact assessment (FRIA)?** EU AI Act Art. 27 requires a FRIA for certain deployers of high-risk AI systems (public bodies and private entities providing public services, plus certain creditworthiness and insurance-risk-assessment use cases). Check each regime for an equivalent fundamental-rights or human-rights impact assessment that is a distinct deliverable from this AIA. If a FRIA (or regime equivalent) is required, flag it as a separate deliverable in the recommendation and conditions — do not treat this AIA as a substitute.

Don't assume internal-only systems are out of scope — most regimes treat employee data as personal data and employee monitoring as consequential. Verify the specific rule.

**Provider-vs-deployer split (when `AI role: Both`).** If `~/.claude/plugins/config/claude-for-legal/ai-governance-legal/CLAUDE.md` → `## Company profile` → `AI role` is `Both` (the company is both a provider/builder and a deployer), Section 6 MUST include a provider-vs-deployer mapping table per regime. Most regimes impose materially different obligations on providers (or builders) versus deployers (or users) — collapsing them into one undifferentiated list misses obligations and conflates risks. Do not combine provider and deployer obligations into a single section. Produce, per regime:

| Obligation | As provider | As deployer |
|---|---|---|
| [specific obligation, pinpoint cite] | [what applies / does not apply / with what carve-outs] | [what applies / does not apply / with what carve-outs] |
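
A small sketch of producing that table so that neither role is left blank, assuming the researched obligations are held as three-part rows. `split_table` is a hypothetical helper and the row content is placeholder text, not a statement of any regime's rules.

```python
def split_table(rows: list[tuple[str, str, str]]) -> str:
    """Hypothetical helper: render (obligation, as provider, as deployer) rows as markdown."""
    lines = ["| Obligation | As provider | As deployer |", "|---|---|---|"]
    for obligation, provider, deployer in rows:
        # An empty cell hides a gap; "does not apply" must be stated explicitly.
        if not (provider.strip() and deployer.strip()):
            raise ValueError(f"both roles must be addressed: {obligation}")
        lines.append(f"| {obligation} | {provider} | {deployer} |")
    return "\n".join(lines)


# Placeholder row for illustration only.
table = split_table([("[obligation, pinpoint cite]", "applies", "does not apply")])
```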

**If a high-risk or equivalent classification applies:**
Flag it in the assessment, citing the specific provision and regime. State that this AIA documents the internal review but does not substitute for any formal conformity assessment the regime requires. Recommend external legal review before deployment in the affected jurisdiction.

Capture the classification and the cited authority in the assessment output.

---

## Step 4: Write the assessment

**Use the seed structure from `~/.claude/plugins/config/claude-for-legal/ai-governance-legal/CLAUDE.md`.** If none was captured, use this default:

```markdown
[WORK-PRODUCT HEADER — per plugin config ## Outputs — differs by role; see `## Who's using this`]

# AI Impact Assessment: [System/Feature Name]

**Prepared by:** [name] | **Date:** [date] | **Status:** DRAFT / APPROVED
**System owner:** [name] | **AI governance reviewer:** [name]
**Governance tier:** [Standard / Elevated / High]
**Track:** [Fast track / Full assessment]

---

## Executive summary

[Two sentences: what this AI does and whether it's okay to deploy. E.g., "This
system uses a third-party LLM to draft initial responses to customer support tickets
before human agent review. Processing is consistent with the company's AI policy;
three conditions required before production deployment."]

**Overall risk:** 🟢 Low / 🟡 Medium / 🟠 High / 🔴 Very high

---

## 1. System description

**What it does:** [plain English — not marketing]
**Model / vendor:** [who's providing the AI]
**Deployment mode:** [Assistive / Augmentative / Automated]
**Output type:** [text / score / classification / recommendation / action]
**Status:** [Not started / Pilot / Production]

---

## 2. Affected parties

**Who it acts on:** [employees / customers / third parties]
**Scale:** [how many people, how often]
**Harm if wrong:** [most realistic worst case — specific, not generic]
**Vulnerable groups in scope:** [yes — [who] / no]

---

## 3. Data inputs

**Data categories used:** [specific fields, not "user data"]
**Personal data:** [yes — [whose] / no]
**Data leaves perimeter?** [yes — to [vendor] / no]
**Model training:** [company data used / foundation model / fine-tuned on [dataset]]

---

## 4. Decision-making and oversight

**Human in the loop:** [Always / Nominally (rubber-stamp risk) / No]
**Override mechanism:** [how a human can intervene or correct]
**Appeals / correction for affected parties:** [yes — [how] / no]
**Named owner:** [name or role]

---

## 5. Accuracy and bias

**Error rate:** [known / estimated / untested]
**Failure mode:** [what happens when it's wrong — surfaced? logged? corrected?]
**Bias testing:** [done — [results] / not done / not applicable]

---

## 6. Regulatory classification

*[One subsection per regime in the regulatory footprint that applies to this system.]*

**Regime:** [name]
**Classification under this regime:** [tier, with pinpoint citation to the controlling provision]
**Prohibited practices triggered:** [none identified / [specific provision and why]]
**Applicable obligations:** [researched list with citations — transparency, documentation, human oversight, testing, registration, etc.]
**Fundamental-rights impact assessment required?** [Yes — e.g., EU AI Act Art. 27 FRIA applies / regime equivalent / No / Not applicable. If yes, this is a separate deliverable, not subsumed by this AIA.]
**Effective / enforcement date:** [date(s)]
**Ambiguity or open interpretation:** [flag anything not yet settled]

**Provider-vs-deployer obligation split (required if `AI role: Both`):**

| Obligation | As provider | As deployer |
|---|---|---|
| [specific obligation + pinpoint cite] | [what applies / does not apply] | [what applies / does not apply] |

---

## 7. AI policy consistency

| Policy commitment | Consistent? | Notes |
|---|---|---|
| [commitment from `~/.claude/plugins/config/claude-for-legal/ai-governance-legal/CLAUDE.md` AI policy section] | 🟢 / 🟡 / 🟠 / 🔴 | |

[If any item is 🟡 or worse: policy update needed before deployment, or design needs to change.
One of them has to change — not both flagged and left open.]

---

## 8. Risks and mitigations

| # | Risk | Likelihood | Impact | Mitigation | Status | Owner |
|---|---|---|---|---|---|---|
| 1 | [specific risk tied to this design — not "AI hallucination" generically] | L/M/H | L/M/H | [specific control] | Done / Planned / Gap | [name] |

**Residual risk after mitigations:** [assessment]

---

## 9. Recommendation

**[APPROVED / APPROVED WITH CONDITIONS / CHANGES REQUIRED / NOT APPROVED]**

**Conditions (if any):**
- [ ] [specific action before deployment — owner, deadline]

**Privacy review required?** [Yes — run `/privacy-legal:pia-generation`, if the plugin is installed /
No]

**Sign-off:** [name, date]

---

## Cite check

Regulatory citations in Section 6 (and anywhere else) were generated by an AI model and have not been verified against primary sources. Before the assessment is certified or relied on, run a verification pass against a legal research tool (Westlaw, EUR-Lex, or your firm's platform) for each cited provision — confirm the pinpoint, currency, and any delegated or implementing acts. The AI regulatory landscape shifts quickly; verify before advising. Source tags on each citation (e.g., `[EUR-Lex]`, `[web search — verify]`) show where it came from; `verify` tags carry higher fabrication risk and should be checked first.
```

**Before certifying the AIA (the Sign-off step, marking Status: APPROVED):** Read `## Who's using this` in `~/.claude/plugins/config/claude-for-legal/ai-governance-legal/CLAUDE.md`. If the Role is Non-lawyer:

> Certifying this AIA has legal consequences — it becomes the record the company relies on if a regulator or affected party asks how this use case was assessed. Have you reviewed this with an attorney? If yes, proceed. If no, here's a brief to bring to them:
>
> [Generate a 1-page summary: the system, the regulatory classification, the risks identified, the mitigations in place, residual risk, open questions, what to ask the attorney before certifying.]
>
> If you need to find an attorney, solicitor, barrister, or other authorised legal professional: your professional regulator's referral service is the fastest starting point (state bar in the US, SRA/Bar Standards Board in England & Wales, Law Society in Scotland/NI/Ireland/Canada/Australia, or your jurisdiction's equivalent).

Do not proceed past this gate without an explicit yes. DRAFT assessments for attorney review do not require the gate — certification does.
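
The gate can be sketched as a fail-closed check, assuming the user's reply is captured as text and that only a literal "yes" counts as explicit. `may_set_status` is a hypothetical name; the role and status values come from the rules above.

```python
from typing import Optional


def may_set_status(status: str, role: str, reviewed_with_attorney: Optional[str]) -> bool:
    """Hypothetical helper: whether the AIA may be marked with `status`."""
    if status != "APPROVED":
        return True  # drafts for attorney review skip the gate
    if role != "Non-lawyer":
        return True  # the gate targets the Non-lawyer role
    # Assumption: only a literal "yes" is explicit; silence or hedging blocks certification.
    return (reviewed_with_attorney or "").strip().lower() == "yes"
```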

---

## Risk quality standards

Same standard as the PIA skill — risks must be **specific and tied to the design**.

| Bad risk | Why bad | Better |
|---|---|---|
| "AI hallucination" | Applies to every LLM; says nothing | "Model may generate plausible but incorrect legal citations — support agents have no current verification step before sending to customers" |
| "Bias" | Too vague | "Résumé scoring model trained on historical hires; if historical cohort was demographically homogeneous, underrepresented candidates may be systematically scored lower" |
| "Vendor risk" | Circular | "OpenAI's terms permit training on API inputs by default; unless the opt-out is confirmed in the agreement, customer support messages may be used to train the model" |

Aim for 2-5 real risks, not 12 padded ones.

---

## AI policy diff

Every assessment should cross-check against the AI policy commitments in `~/.claude/plugins/config/claude-for-legal/ai-governance-legal/CLAUDE.md`.
Common drift:

- Policy prohibits AI use in [category] — this use case is that category. Stop.
- Policy requires human review — this deployment has no human step. Design needs to change.
- Policy requires disclosure to affected parties — disclosure mechanism hasn't been built.
- Approved vendor list exists — this vendor isn't on it. Procurement step required.

Flag every mismatch. Either the policy or the design has to change before deployment.
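
A minimal sketch of that rule, assuming each commitment has been rated on the template's four-color scale (spelled out as words here) and carries an optional resolution. `open_mismatches`, the resolution labels, and the sample rows are hypothetical.

```python
from typing import Optional

# Hypothetical labels for the two acceptable ways to close a mismatch.
RESOLUTIONS = {"policy update", "design change"}


def open_mismatches(rows: list[tuple[str, str, Optional[str]]]) -> list[str]:
    """Return commitments rated yellow or worse that have no resolution yet."""
    return [
        commitment
        for commitment, rating, resolution in rows
        if rating != "green" and resolution not in RESOLUTIONS
    ]


# Illustrative rows modeled on the drift patterns above.
blocking = open_mismatches([
    ("human review", "red", "design change"),
    ("disclosure to affected parties", "yellow", None),
    ("approved vendor", "green", None),
])
```

Anything left in `blocking` is a mismatch that was flagged but not resolved, so deployment waits on it.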

---

## Handoffs

- **To product / engineering:** Conditions list with owners and deadlines. Not
  "add oversight" — "add a human review step before any automated email is sent,
  owner: [product lead], before launch."
- **To privacy:** If personal data is involved, flag: "Run `/privacy-legal:pia-generation [system name]` in parallel, if the plugin is installed — the AIA doesn't substitute for a PIA."
- **To vendor-ai-review:** If a new vendor is involved, flag: "If there's no AI addendum reviewed for [vendor], run `/ai-governance-legal:vendor-ai-review` before production."
- **To reg-gap-analysis:** If new regulatory obligations emerged (EU AI Act high-risk classification, new sector rule), hand them off; that skill tracks the gap.
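
These handoffs can be sketched as independent flags, assuming the intake facts are available as simple values. `Condition`, `handoffs`, and their parameters are hypothetical; the recipients and triggers are the ones listed above.

```python
from dataclasses import dataclass


@dataclass
class Condition:
    """Hypothetical record: no defaults, so owner and deadline must be supplied."""
    action: str
    owner: str
    deadline: str


def handoffs(
    conditions: list[Condition],
    personal_data: bool,
    new_vendor: bool,
    new_obligations: bool,
) -> list[str]:
    """Return the recipients this assessment hands off to."""
    # Flags are independent; one assessment can trigger all four.
    flags = {
        "product / engineering": bool(conditions),
        "privacy": personal_data,
        "vendor-ai-review": new_vendor,
        "reg-gap-analysis": new_obligations,
    }
    return [recipient for recipient, triggered in flags.items() if triggered]
```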

---

## Close with the next-steps decision tree

End with the next-steps decision tree per CLAUDE.md `## Outputs`. Customize the options to what this skill just produced — the five default branches (draft the X, escalate, get more facts, watch and wait, something else) are a starting point, not a lock-in. The tree is the output; the lawyer picks.

## What this skill does not do

- It doesn't approve the deployment. A human signs the assessment.
- It doesn't constitute any regulatory conformity assessment — where a regime (e.g., EU AI Act) requires a formal conformity assessment, that is a separate exercise requiring external legal review and technical documentation beyond what's here.
- It doesn't design the mitigations. It describes what needs mitigating; engineering
  designs the fix.
- It doesn't substitute for a PIA when personal data is involved. Run both.
