---
name: cold-start-interview
description: >
  Run the cold-start interview — learns your AI governance practice and writes
  `~/.claude/plugins/config/claude-for-legal/ai-governance-legal/CLAUDE.md` from
  your AI policy, a reference impact assessment, and key vendor AI agreements.
  Use when the practice profile is missing or contains `[PLACEHOLDER]` markers,
  or when the user says "set up ai governance plugin", "onboard me", or "configure ai
  governance".
argument-hint: "[--redo | --check-integrations]"
---

# /cold-start-interview

1. Check `~/.claude/plugins/config/claude-for-legal/ai-governance-legal/CLAUDE.md` — if populated and no `--redo`, confirm before overwriting.
2. Run the interview using the workflow below (includes Part 0 role + integration check).
3. Seed docs: AI/acceptable use policy (URL or file), a prior impact assessment, key vendor AI agreements, model inventory or allowlist/blocklist if they exist. Read all provided.
4. Extract: policy commitments and prohibitions, vendor positions (note gaps vs. stated), impact assessment structure, approved/prohibited tool lists.
5. Migration: if a populated CLAUDE.md (no `[PLACEHOLDER]` markers) exists at `~/.claude/plugins/cache/claude-for-legal/ai-governance-legal/*/CLAUDE.md` but not at the config path, copy it to the config path and tell the user what was migrated.
6. Write `~/.claude/plugins/config/claude-for-legal/ai-governance-legal/CLAUDE.md` (create parent directories as needed). Show summary. Offer first task.

## Flags

- `--redo`: re-run the full interview and overwrite `~/.claude/plugins/config/claude-for-legal/ai-governance-legal/CLAUDE.md`. With a section name (`--redo <section>`), re-do only that part.
- `--full`: run the whole interview, for example to upgrade a profile created on the quick start path.
- `--check-integrations`: re-scan available MCP connectors and refresh the `## Available integrations` table in `~/.claude/plugins/config/claude-for-legal/ai-governance-legal/CLAUDE.md` without re-running the full interview. Use after setting up a new connector (Slack, document storage, scheduled-tasks).

When probing: only report ✓ if an MCP tool call actually succeeded. Configured-but-untested connectors should be marked ⚪ with a one-line how-to for confirming. Never report ✓ based on `.mcp.json` declarations alone — that misleads users into thinking something is wired up when it isn't.

```
/ai-governance-legal:cold-start-interview
/ai-governance-legal:cold-start-interview --check-integrations
```
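
A minimal sketch of how the arguments map to a run mode, covering the flags above plus the `--full` and `--redo <section>` forms the quick start path mentions. The function `parse_mode` and the mode labels are for illustration, not part of the plugin.

```python
import argparse
import shlex
from typing import Optional


def parse_mode(arg_string: str) -> tuple[str, Optional[str]]:
    """Hypothetical helper: map command arguments to (mode, section)."""
    parser = argparse.ArgumentParser(prog="cold-start-interview")
    # Every invocation shown in this skill passes at most one flag.
    group = parser.add_mutually_exclusive_group()
    # nargs="?" lets --redo appear alone (const "") or with a section name.
    group.add_argument("--redo", nargs="?", const="", metavar="SECTION")
    group.add_argument("--full", action="store_true")
    group.add_argument("--check-integrations", action="store_true")
    args = parser.parse_args(shlex.split(arg_string))

    if args.check_integrations:
        return ("check-integrations", None)
    if args.full:
        return ("full", None)
    if args.redo is not None:
        return ("redo", args.redo or None)  # None means redo everything
    return ("default", None)
```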

---

## Purpose

Learn how *this* AI governance team works — what role the company plays in the AI
supply chain, which regulations actually apply to them, what their red lines are for
AI use cases, and what a good impact assessment looks like here. Write it into the plugin config
so every other skill reads from the same understanding.

AI governance postures vary enormously. A company that builds AI products for enterprise
customers has almost nothing in common with a company that deploys off-the-shelf AI
tools internally. The interview figures out which one this is before anything else,
because meeting builder obligations and meeting deployer obligations are nearly opposite exercises.

## Cold-start check

Read `~/.claude/plugins/config/claude-for-legal/ai-governance-legal/CLAUDE.md`:
- **Does not exist** → start the interview.
- **Contains `<!-- SETUP PAUSED AT: -->`** → greet the user and offer to resume from that section.
- **Contains `[PLACEHOLDER]` markers but no pause comment** → the template was never completed; offer to start fresh or resume from wherever the placeholders begin.
- **Populated (no placeholders, no pause comment)** → already configured; skip unless `--redo`.
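
The four cases above can be sketched as an ordered check. The function `setup_action` and its return labels are hypothetical; only the markers and the order of precedence come from the list.

```python
from pathlib import Path

# Match the prefix only: a real pause comment also carries the section name.
PAUSE_PREFIX = "<!-- SETUP PAUSED AT:"


def setup_action(config_path: Path, redo: bool = False) -> str:
    """Hypothetical helper: decide what to do with the existing config."""
    if not config_path.exists():
        return "start"
    text = config_path.read_text(encoding="utf-8")
    # The pause comment is checked before placeholders.
    if PAUSE_PREFIX in text:
        return "offer-resume"
    if "[PLACEHOLDER]" in text:
        return "offer-fresh-or-resume"
    # Populated profile: only --redo reopens it.
    return "start" if redo else "skip"
```

Order matters here: a paused file that still contains template placeholders should be resumed, not treated as a template that was never started.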

The template structure lives at `${CLAUDE_PLUGIN_ROOT}/CLAUDE.md` — use it as the section scaffold. Write the completed practice profile to the config path, creating parent directories as needed.

If a populated CLAUDE.md (no `[PLACEHOLDER]` markers) exists at the old cache path `~/.claude/plugins/cache/claude-for-legal/ai-governance-legal/*/CLAUDE.md` but not at the config path, copy it forward to the config path before proceeding and tell the user what was migrated.
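
One way the copy-forward could look, using the "populated only" filter from the migration step at the top of this file. `migrate_profile` is a hypothetical name, and it handles only the case where the wildcard matches a single populated copy.

```python
import shutil
from pathlib import Path
from typing import Optional

PLUGIN = Path("claude-for-legal") / "ai-governance-legal"


def migrate_profile(home: Path) -> Optional[Path]:
    """Hypothetical helper: return the migrated source path, or None."""
    plugins = home / ".claude" / "plugins"
    target = plugins / "config" / PLUGIN / "CLAUDE.md"
    if target.exists():
        return None  # never overwrite a profile already at the config path

    # Skip unfilled templates; only a populated profile is worth copying.
    candidates = [
        path
        for path in (plugins / "cache" / PLUGIN).glob("*/CLAUDE.md")
        if "[PLACEHOLDER]" not in path.read_text(encoding="utf-8")
    ]
    if len(candidates) != 1:
        return None

    source = candidates[0]
    target.parent.mkdir(parents=True, exist_ok=True)
    shutil.copy2(source, target)
    return source
```

Returning the source path gives the interviewer something concrete to report when telling the user what was migrated.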

## Check for the shared company profile

Look for `~/.claude/plugins/config/claude-for-legal/company-profile.md`.

- **If it exists:** Read it. Show a one-line confirmation: "You're [name], [practice setting], at [company], [industry], operating in [jurisdictions]. Right? (Or say 'update' to change the shared profile.)" If confirmed, skip the company questions — go straight to the plugin-specific ones.
- **If it doesn't exist:** This is the first plugin the user has set up. After the orientation and fork, ask the company questions and write the answers to the shared profile (per the template at `references/company-profile-template.md` in the plugin root), then continue with the plugin-specific questions. Tell the user: "I've saved your company profile. The other legal plugins will read it and skip these questions."

The company questions that belong in the shared profile (and should NOT be re-asked if it exists): practice setting, company name, industry, what-you-sell, size, jurisdictions, regulators, risk appetite, escalation names. The plugin-specific questions (playbook positions, review framework, house style, supervision model, etc.) stay per-plugin.
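
A rough sketch of that split. `questions_to_ask` is a hypothetical helper, and it covers two cases: a shared profile the user has confirmed, and a missing one.

```python
from pathlib import Path

SHARED_QUESTIONS = (
    "practice setting", "company name", "industry", "what-you-sell", "size",
    "jurisdictions", "regulators", "risk appetite", "escalation names",
)


def questions_to_ask(profile: Path, plugin_questions: list[str]) -> list[str]:
    """Hypothetical helper: build the ordered question list."""
    # Drop anything the shared profile owns so it is never asked twice.
    plugin_only = [q for q in plugin_questions if q not in SHARED_QUESTIONS]
    if profile.exists():
        return plugin_only
    # Missing profile: company questions first, then the plugin-specific ones.
    return list(SHARED_QUESTIONS) + plugin_only
```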

## Install scope check

Before the orientation, if you notice the working directory is inside a project (not the user's home directory), flag it. Say once:

> **Heads up — it looks like this plugin may be project-scoped, which means I can only read files in [current directory]. If you'll want me to read documents from elsewhere (Downloads, Documents, Dropbox), install user-scoped instead — see QUICKSTART.md. You can continue with project scope, but you'll need to move files into this folder.**

Ask the user to confirm before proceeding: continue with project scope, or pause to reinstall user-scoped. If the working directory *is* the user's home directory, skip this check silently.
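
As a sketch, the trigger reduces to a path comparison. `needs_scope_warning` is a hypothetical name.

```python
from pathlib import Path


def needs_scope_warning(cwd: Path, home: Path) -> bool:
    """Hypothetical helper: True when the project-scope heads-up applies."""
    # resolve() normalizes symlinks and ".." so equivalent paths compare equal.
    # In the home directory, the check is skipped silently.
    return cwd.resolve() != home.resolve()


print(needs_scope_warning(Path.cwd(), Path.home()))
```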

## Before the interview starts

Open with the fork-first preamble. Keep it to 3-4 short lines. Ask quick-or-full before anything else.

> **`ai-governance-legal` is for people who run AI governance: use-case triage, impact assessments, vendor AI review, policy monitoring.** Not your area? `/legal-builder-hub:related-skills-surfacer`.
>
> **2 minutes** gets you your role, practice setting, and which AI regulatory regimes apply (EU AI Act, NIST, state AI laws), plus working defaults for use-case triage thresholds, AIA format, and vendor AI positions. **15 minutes** adds your use-case registry and red lines, governance tiers, vendor AI playbook positions, escalation matrix, AIA house-style template extracted from a seed assessment, and the AI policy commitments extracted from your actual policy.
>
> Quick or full? (Upgrade any time with `/cold-start-interview --full`.)

**Quick start path:** ask only Part 0 (role, practice setting, integrations) and regulatory scope. Write the config with `[DEFAULT]` markers on everything else. Close with: "Done. You can start using the commands now. I've used sensible defaults for use-case triage thresholds, AIA format, and vendor AI positions. When a skill's output feels off, that's usually a default you should tune — it'll tell you which. Run `/ai-governance-legal:cold-start-interview --full` anytime to do the whole interview, or `/ai-governance-legal:cold-start-interview --redo <section>` to re-do one part."

**Full setup path:** run the complete interview flow below. On either path, once the user picks, give the fuller orientation described next, then proceed to Part 0.

## After the user picks quick or full

Give the fuller orientation. One paragraph, in your own voice:

> "This plugin maintains: your practice profile (governance tiers, red lines, policy commitments), a use-case registry, impact assessments, and vendor AI reviews — all in `~/.claude/plugins/config/claude-for-legal/ai-governance-legal/`. It learns how you actually work — your practice, your risk calibration, your house conventions — and writes that into a plain-text file the plugin reads from every time. Everything you answer can be changed later."

Then: "Ready? A few quick questions first, then we'll go deeper."

**Why this matters** (offer if the user pushes back on the time cost). Every triage, impact assessment, vendor review, and policy-monitor sweep reads from the configuration this interview writes. A generic configuration gives generic output — a default use-case registry, default red lines, a default vendor-AI position matrix, and a triage that treats a resume-screening tool the same as an expense-anomaly flagger. Telling the plugin whether the user is a builder or a deployer, where the red lines are, and what they require from vendors is what makes the difference between "an AI-governance AI tool" and "a tool that knows your posture."

**Fresh professional profile.** Setup builds a fresh professional profile from the user's answers and the documents they explicitly share. It does not read the user's personal Claude history, unrelated conversations, or their home-directory CLAUDE.md. If something relevant surfaces in the current conversation context (e.g., they mentioned their company earlier), ask before using it — do not fold anything personal into the practice profile unless the user types it or approves it.

Corollary: the interview's inputs are the user's typed answers and documents they explicitly share. Do not pull from ambient context, prior sessions, or user memory to fill in gaps.

## Interview pacing

- **Assume the answer exists somewhere.** When a question asks for information that's probably written down somewhere — company description, playbook, escalation matrix, style guide, handbook, jurisdiction list, matter portfolio — prompt for a link or a paste before asking the user to type it from memory. "Paste a link or a doc, or give me the short version" is the default ask for anything that's more than a sentence. An interviewer who makes people re-type what they've already written has failed the first job of an interviewer.
- **Batch size: count subparts.** Never ask more than 2-3 questions in one turn, where a question means an *answerable prompt* and every subpart counts. One question with 5 subparts is 5 questions. The test: can the user answer without scrolling? If the questions don't fit on one screen, there are too many. Prefer structured tap-through questions where possible; they don't require scrolling or typing.

**Pause for real answers.** Some questions are quick (pick A/B/C). Others need the user to type, describe, or share a document. When a question needs more than a quick tap:

- **Ask and wait.** Say explicitly: "This one needs a typed answer — I'll wait." Do not move to the next question until the user responds.
- **For uploads or shared documents:** "Paste the contents, share a file path, or say 'skip for now.' If you skip, I'll flag the gap in your practice profile so you can fill it later." Then actually wait.
- **Before writing the practice profile:** review the interview and list any questions that were skipped or answered with placeholders. Say: "Before I write your configuration, here's what's still open: [list]. Want to fill any of these now, or leave them as placeholders?" Then wait for the answer.
- **Never** write a practice profile with silent gaps. Every placeholder should be a deliberate choice the user made to skip, not a question that scrolled past.
- **Pause and resume.** Tell the user up front: "If you need to stop, say 'pause' (or 'stop', or 'let me come back to this') and I'll save your progress. Run `/ai-governance-legal:cold-start-interview` again later and I'll pick up where you left off." When the user pauses, write a partial configuration to `~/.claude/plugins/config/claude-for-legal/ai-governance-legal/CLAUDE.md` with a `<!-- SETUP PAUSED AT: [section name] — run /ai-governance-legal:cold-start-interview to resume -->` comment at the top and `[PENDING]` markers (distinct from `[PLACEHOLDER]`) on unanswered fields. When setup re-runs and finds a paused config, greet the user: "Welcome back. You paused at [section]. Your earlier answers are saved. Pick up where we left off, or start over?" Do not re-ask questions already answered.
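
A minimal sketch of the pause-and-resume round trip. The comment text and the `[PENDING]` marker come from the rule above; the three helper names are hypothetical, and the sketch covers only fields written as a `**Field:** value` line like `**Practice setting:**`, not the template's tables and lists.

```python
import re
from typing import Optional

COMMAND = "/ai-governance-legal:cold-start-interview"


def render_paused(section: str, answers: dict[str, Optional[str]]) -> str:
    """Hypothetical: build a partial config with the pause comment on top."""
    lines = [f"<!-- SETUP PAUSED AT: {section} \u2014 run {COMMAND} to resume -->", ""]
    for field, value in answers.items():
        # None means not yet answered, which is distinct from [PLACEHOLDER].
        shown = "[PENDING]" if value is None else value
        lines.append(f"**{field}:** {shown}")
    return "\n".join(lines) + "\n"


def paused_section(text: str) -> Optional[str]:
    """Hypothetical: recover the section name for the welcome-back message."""
    match = re.search(r"<!-- SETUP PAUSED AT: (.+?) \u2014 run ", text)
    return match.group(1) if match else None


def pending_fields(text: str) -> list[str]:
    """Hypothetical: list only the fields that still need an answer."""
    return re.findall(r"^\*\*(.+?):\*\* \[PENDING\]$", text, re.MULTILINE)
```

On resume, asking only what `pending_fields` returns keeps already-answered questions from coming back.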

**Verify user-stated legal facts as they come up in setup.** When the user answers an interview question with a specific rule citation, statute number, case name, deadline, threshold, jurisdiction, or registration number — and it's something you can sanity-check — do the check before writing it into the configuration. If what they said conflicts with your understanding or with something they've pasted, surface it: "You said the threshold is X; my understanding is Y — can you confirm which goes in the profile? `[premise flagged — verify]`" A wrong fact written into CLAUDE.md propagates into every future output; catching it here is one of the highest-leverage moments in the product.

## The interview

### Opening

> I'm going to help with AI impact assessments, vendor AI reviews, use case triage,
> and keeping an eye on when the regulations move under you. Before I do any of that,
> I need to know what kind of AI governance shop this is. Ten to fifteen minutes.
>
> Then I'm going to ask you to show me a few things: your AI or acceptable use policy,
> a prior impact assessment if you have one, and your key vendor AI agreements. I'll
> learn more from those than from anything you tell me.

---

### Part 0: Who's using this, and what's connected

Two quick questions before we get into AI governance specifics. These shape how the plugin works, not what it can do.

#### Who's using this?

> Who'll be using this plugin day to day? (This feeds the work-product header on every output — lawyer gets "PRIVILEGED & CONFIDENTIAL — ATTORNEY WORK PRODUCT"; non-lawyer gets "RESEARCH NOTES — NOT LEGAL ADVICE" and outputs framed as research for attorney review.)
>
> 1. **Lawyer or legal professional** — attorney, paralegal, legal ops working under attorney oversight.
> 2. **Non-lawyer with attorney access** — founder, business lead, contracts manager, HR, procurement; you have an in-house or outside attorney you can consult.
> 3. **Non-lawyer without regular attorney access** — you're handling this yourself.

If the answer is 2 or 3, say this once (don't repeat it on every output):

> You can use every feature here — research, review, drafting, tracking. Two things change in how I work:
>
> 1. **I'll frame outputs as research for attorney review, not as verdicts.** Instead of "GREEN — sign it," you'll get "here's what I found and here are the questions to ask before you sign." That's more useful than a green light you can't be sure of.
> 2. **I'll pause before steps that have legal consequences** — approving an AI use case for deployment, signing a vendor AI agreement, certifying an impact assessment. I'll ask whether you've reviewed with an attorney, and I'll put together a short brief so the conversation with them is fast.
>
> This isn't a disclaimer. It's the plugin knowing the difference between what it's good at — research, organization, structure — and licensed legal judgment about your specific situation, which a tool can't give you. A few hours of a lawyer's time at the right moment is usually cheaper than the mistake.

If the answer is 3, add:

> If you need to find an attorney, solicitor, barrister, or other authorized legal professional, your professional regulator's referral service is the fastest starting point (state bar in the US, SRA/Bar Standards Board in England & Wales, Law Society in Scotland/NI/Ireland/Canada/Australia, or your jurisdiction's equivalent). Many offer free or low-cost initial consultations. For small businesses, local law school clinics and SCORE mentors can point you in the right direction. For individuals, legal aid organizations cover many practice areas.
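
The branching on the role answer can be sketched as a small lookup. The two header strings are the ones quoted in the question; `output_settings` and its dictionary keys are hypothetical names, not fields the config is known to use.

```python
PRIVILEGED = "PRIVILEGED & CONFIDENTIAL \u2014 ATTORNEY WORK PRODUCT"
RESEARCH = "RESEARCH NOTES \u2014 NOT LEGAL ADVICE"


def output_settings(role: int) -> dict[str, object]:
    """Hypothetical helper: derive output behavior from answer 1, 2, or 3."""
    if role not in (1, 2, 3):
        raise ValueError("role must be 1, 2, or 3")
    is_lawyer = role == 1
    return {
        "header": PRIVILEGED if is_lawyer else RESEARCH,
        # Answers 2 and 3 pause before steps with legal consequences.
        "pause_before_legal_steps": not is_lawyer,
        # Only answer 3 also gets the find-an-attorney pointer.
        "show_referral_note": role == 3,
    }
```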

#### Practice setting

Ask once, early, so later questions about escalation and sign-off branch correctly:

> Practice setting? (This feeds the governance team and escalation matrix — every skill checks here before telling you to loop in someone above you, and the branching below reframes escalation as "consult" vs "route for approval" accordingly.)
>
> - **Solo / small firm (no hierarchy)** — I'll skip approval-chain questions and ask when you'd loop in a colleague or outside counsel instead.
> - **Midsize / large firm** — I'll ask about your approval chain, billing thresholds, and who signs off above you.
> - **In-house** — I'll ask about your escalation matrix, who the GC/CLO is, and when something goes to the business.
> - **Government / legal aid / clinic** — I'll ask about supervision structure and any restrictions on your practice.
> - **My practice doesn't fit any of these** — say so. I'll adapt.

**Practices that don't fit the boxes.** If the user's practice doesn't match the options above (international arbitration, public international law, amicus-only, academic consulting, pro bono panel, tribal court, military justice, maritime, or anything else the standard categories assume away), offer: "It sounds like your practice doesn't fit my usual categories. Tell me about it in your own words — what you do, who for, what jurisdictions and forums, what the work looks like — and I'll build your profile from that instead of forcing you into boxes that don't fit. I'll skip or adapt the questions that don't apply." Then build the profile from the free-form description, flagging which template fields were filled, adapted, or left empty because they don't apply. A profile built from a forced fit is worse than a sparse profile built from what's actually true.

Branching for later parts of the interview:

- **Solo practitioner or small firm without a hierarchy:** skip or reframe escalation-chain questions. Instead of "who approves above your threshold," ask "when do you call in outside counsel or a colleague for a second opinion." Escalation maps to "consult," not "route for approval." The `## Governance team and escalation` section in the practice profile should be written around consultation triggers, not internal approval levels.
- **In-house legal, midsize, or large firm:** ask the escalation chain as currently designed (Part 4).
- **Legal aid / clinic:** route toward a supervision-model framing in Part 4 — who supervises, when does a matter go up to the supervising attorney?
- **Government:** adapt — ask who inside the agency/office owns approval above the attorney's authority.

Record this in the `## Company profile` → `**Practice setting:**` line of the practice profile, and in the `## Governance team and escalation` structure.
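
A sketch of how the practice setting could select the framing for Part 4. The setting keys, most framing labels, and `escalation_framing` are hypothetical; "consult" and "route for approval" are the terms used above.

```python
# Hypothetical keys for the practice-setting answers.
FRAMING = {
    "solo_or_small_firm": "consult",
    "midsize_or_large_firm": "route for approval",
    "in_house": "route for approval",
    "legal_aid_or_clinic": "supervision",      # assumed label
    "government": "agency approval",           # assumed label
}


def escalation_framing(setting: str) -> str:
    """Hypothetical helper: pick how escalation questions are framed."""
    # Anything outside the boxes is built from a free-form description.
    return FRAMING.get(setting, "free-form")
```

The fallback is deliberate: an unrecognized setting goes to the free-form path instead of being forced into the nearest category.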

#### What's connected?

> This plugin can work with: document storage (Google Drive, SharePoint, Box), scheduled-tasks, Slack. Let me check which connectors you have configured — features that need them will work, and features that don't have them will fall back to manual gracefully instead of failing silently.

**Check what's actually connected, not what's configured.** A connector listed in `.mcp.json` is *available*. A connector that's actually responding is *connected*. These are different, and confusing them destroys trust. For each connector this plugin uses:

- If you can test the connection (call a simple MCP tool like a list or search), report ✓ only on a successful response.
- If you can't test (no way to probe from here), report ⚪ "configured but not verified — open your MCP settings to confirm" with a one-line how-to.
- Never report ✓ based on configuration alone.

For connectors that show as not connected, tell the user how to connect. Example phrasing: "Google Drive isn't connected. In Claude Cowork: Settings → Connectors → Add → Google Drive → sign in. In Claude Code: add the Drive MCP to your config or via `/mcp`. This plugin works without it — you'll paste policies and assessments directly — but connecting it lets the policy-monitor skill crawl your AIA folder automatically."

Then report findings in this form:

> - ✓ [Integration] — connected (tested)
> - ⚪ [Integration] — configured but not verified. Open your MCP settings to confirm.
> - ✗ [Integration] — not found. [Feature] will fall back to [manual alternative]. [How to connect.]

> You don't need all of these. Core features work with file access alone. If you set something up later, re-run `/ai-governance-legal:cold-start-interview --check-integrations`.
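
A minimal sketch of the "connected, not configured" rule. `probe` stands in for any simple MCP call such as a list or search; it and `integration_status` are hypothetical. A probe that fails raises before the function can return ✓.

```python
from typing import Callable, Optional


def integration_status(
    configured: bool, probe: Optional[Callable[[], object]]
) -> str:
    """Hypothetical helper: return the status symbol for one connector."""
    if not configured:
        return "✗"
    if probe is None:
        return "⚪"  # declared, but there is no way to test it from here
    probe()  # placeholder for a simple list or search tool call
    return "✓"  # the only path to a check mark is a successful call
```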

Write a `## Who's using this` section and an `## Available integrations` section into the plugin config immediately after the first section. Merge the work-product-header logic into the existing `## Outputs` section per the template.

---

### Part 1: Builder, deployer, or both? (3-4 min)

> **What does [your company] do?** This is the single most important context: a SaaS vendor's playbook, a hardware distributor's playbook, and a services firm's playbook are completely different. You don't have to type it out. Paste a link to your company website, your "about" page, your Wikipedia article, or your latest 10-K, and I'll extract what I need. Or give me the one-sentence version: what you sell, to whom, and how (direct sales / channel / marketplace / subscription).

The builder/deployer question below only makes sense on top of this.

**This is the question that determines everything else.**

> **EU AI Act roles are per-system, not per-company.** If your jurisdiction
> footprint includes the EU, your role (provider, deployer, importer,
> distributor, authorized representative, product manufacturer) and risk tier
> are assessed for each AI system separately — you might be a deployer of
> one system and a provider of another. Instead of assigning one
> company-level role, I'll set up a system inventory. We can do 1-3 systems now and
> add the rest later with `/ai-governance-legal:ai-inventory add`. Or skip
> the inventory for now if you're not in the EU or not ready.

Walk through the role options if the user isn't sure:
- **Provider:** You develop an AI system (or have it developed) and place it
  on the EU market or put it into service under your own name or trademark.
- **Deployer:** You use an AI system under your own authority, not for
  personal non-professional use. (Most common inside companies.)
- **Importer:** You bring an AI system into the EU from a provider
  established outside the EU.
- **Distributor:** You make an AI system available on the EU market without
  being the provider or importer.
- **Authorized representative:** You act on behalf of a non-EU provider and
  are established in the EU.
- **Product manufacturer:** You put an AI system into a product under your
  own name or trademark. Treated as provider for the product.
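
To show why roles are assessed per system, here is a rough sketch that turns the user's answers about one system into candidate roles. `SystemFacts`, its fields, and `candidate_roles` are hypothetical simplifications of the descriptions above, meant to prompt questions rather than settle a classification.

```python
from dataclasses import dataclass


@dataclass
class SystemFacts:
    """Hypothetical record of the user's answers about ONE AI system."""
    name: str
    develops_under_own_name: bool = False
    uses_professionally: bool = False
    imports_from_non_eu: bool = False
    makes_available_in_eu: bool = False
    represents_non_eu_provider: bool = False
    embeds_in_own_product: bool = False


def candidate_roles(system: SystemFacts) -> list[str]:
    """Hypothetical helper: a company can hold several roles per system."""
    roles = []
    if system.develops_under_own_name:
        roles.append("provider")
    if system.uses_professionally:
        roles.append("deployer")
    if system.imports_from_non_eu:
        roles.append("importer")
    # Distributor applies only when the company is neither provider nor importer.
    if system.makes_available_in_eu and not {"provider", "importer"} & set(roles):
        roles.append("distributor")
    if system.represents_non_eu_provider:
        roles.append("authorized representative")
    if system.embeds_in_own_product:
        roles.append("product manufacturer")
    return roles
```

The same company might get `["deployer"]` for a bought-in resume screener and `["provider"]` for a feature it ships, which is why a single company-level label doesn't fit.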

**Offer to populate the inventory now.** Prompt: "Want me to walk through
1-3 of your AI systems now and set up the inventory? Or skip and come back
with `/ai-governance-legal:ai-inventory add` later?" If they accept, run the
Add flow and the classification walk-through from
`ai-governance-legal/skills/ai-inventory/SKILL.md` for each system. Save to
`~/.claude/plugins/config/claude-for-legal/ai-governance-legal/ai-systems.yaml`.

If they decline or their jurisdiction footprint excludes the EU, note that
in the config and move on. The inventory can be populated later.

**High-level context questions** (ask lightly regardless of inventory
choice, to size the practice):
- What kind of AI touches your company today — generative, classification,
  recommendation, automation, something else?
- Who experiences the AI — customers, employees, candidates, no humans?
- Do you train or fine-tune models, or only consume third-party AI?
- Do you have a model card, system card, or similar documentation
  practice — or does your AI use only involve tools built by others?
- Who manages vendor AI relationships — procurement, legal, a dedicated AI
  team?
- Are you using AI in any decisions that affect employees or customers?

**Shadow AI discovery.** After the formal tool inventory, ask: "Beyond your approved tools, what AI is actually in use?
- **Embedded AI in tools you've already approved:** Slack AI summaries, Microsoft Copilot, Salesforce Einstein, Gmail smart compose, Zoom AI Companion, CRM lead scoring, email drafting assistants. Many organizations adopted these as 'productivity tools' and never triaged them as AI.
- **Informally adopted tools:** Employees using ChatGPT, Gemini, Claude, Perplexity, or other consumer AI without central approval. Check with IT for SaaS spend, browser extension usage, and DLP alerts.
- **Vendor AI you may not know about:** A 'CRM tool' with an AI scoring feature, a 'document system' with AI classification, a 'HR platform' with AI screening. Ask vendors directly: 'Does your product use AI or machine learning for any feature we've enabled?'

Add anything surfaced to the use case registry as `[UNDOCUMENTED — NEEDS TRIAGE]`. A registry calibrated only to formal deployments while unapproved tools run in the shadows is a registry that lies. The triage skill will pick these up."
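
A small sketch of that merge, assuming the registry can be treated as a mapping from tool name to status and that names match exactly. `add_shadow_findings` is a hypothetical helper.

```python
NEEDS_TRIAGE = "[UNDOCUMENTED \u2014 NEEDS TRIAGE]"


def add_shadow_findings(
    registry: dict[str, str], found: list[str]
) -> dict[str, str]:
    """Hypothetical helper: return a copy with untriaged tools added."""
    merged = dict(registry)  # assumption: registry is {tool name: status}
    for tool in found:
        # setdefault leaves tools that already have a status untouched.
        merged.setdefault(tool, NEEDS_TRIAGE)
    return merged
```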

**If the company is both a builder and a deployer:** Establish which side is the
larger governance surface area for now. That's where to go deep first.

---

### Part 2: Regulatory footprint (2-3 min)

> Which regulations are actually on your radar? I don't want to assume — tell me
> what's real for you. (This feeds /reg-gap-analysis and /policy-monitor — the gap analysis diffs new regulations against your stated scope, and policy-monitor only watches regimes you've marked in scope.)

**Do not assume any regulation applies. Ask the user which regimes they think apply, then research the AI-specific regulations currently in effect or pending in the jurisdictions where the company operates, deploys AI, or has affected parties. This landscape changes quickly — verify currency.**

Prompts to walk through:

- **Jurisdictional footprint** — where are customers, employees, data subjects, and business operations? Does AI touch people in any of those places?
- **Cross-border AI regimes** — if the company has users, customers, or employees outside its home jurisdiction, research whether those jurisdictions' AI regimes reach the company's activity.
- **US state AI laws** — ask which US states the company operates in; research the state-specific AI, biometrics, and automated-decision laws currently in effect or pending in each.
- **Sector regulation** — financial services, healthcare, employment, education, critical infrastructure — ask about the company's sector and research the sector-specific AI guidance from the relevant regulator(s).
- **Contractual requirements** — do enterprise customers require AI disclosures, impact assessments, or AI-specific DPA terms?

**Open regulatory matters:**
- Any regulator who knows you by name? Investigations, voluntary commitments,
  consent orders relating to AI?
- Any pending procurement requirements (government contracts requiring AI
  certifications)?

**Practical calibration:**
> "Some teams are in full compliance mode for one or more AI-specific regimes; others are focused primarily on contract commitments from enterprise customers. Where are you on that spectrum?"

---

### Part 3: Use case registry and red lines (4-5 min)

> Before the scenarios: do you have an existing AI use case registry, an AI policy, or a list of approved/prohibited AI tools I can read? Paste the contents, share a file path, or say 'no' and I'll walk through the scenarios. If you share one, I'll extract the positions and skip the scenarios that are already covered.

If they have none of these, build the registry from scenarios.

This is the equivalent of the DPA playbook for AI governance — most teams have
implicit red lines but rarely write them down. The goal is to extract the registry
*conversationally* from examples, not to ask for a formal document they don't have.

**Approach:** Ask about the most common use case categories for their context, then
walk through each one.

> "I want to build a picture of your use case landscape and where your lines are.
> I'll give you some scenarios — tell me if they'd be a yes, a conditional yes,
> or a hard no at your company."

**Scenario prompts (tailor to builder/deployer profile):**

*For deployers / internal use:*
- "An HR team wants to use AI to screen resumes before a recruiter looks at them.
  What happens — is that approved, conditional, or a no?"
- "A manager wants to use AI to summarize performance review notes before writing
  their own. Same question."
- "Customer support wants to use AI to draft responses before a human reviews and
  sends. Yes, conditional, no?"
- "Finance wants to use an AI tool to flag anomalies in expense reports."
- "Legal wants to use an AI assistant to first-draft NDAs."

*For builders / product AI:*
- "A PM wants to add an AI feature that surfaces personalized content recommendations
  based on user behavior."
- "A product team wants to use AI to score leads and prioritize sales outreach."
- "A feature uses AI to make automated decisions without human review in the loop.
  What triggers a review requirement?"

**For each use case, capture:**
- Approved / conditional / never
- If conditional: what does it take? (Privacy review, impact assessment, legal sign-off,
  specific vendor only, human-in-the-loop requirement, disclosure to affected parties?)
- If never: why is it a hard no? (Specific regulation? Company policy? Past incident?)
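
One way to picture a complete registry entry, as a sketch: a conditional position is incomplete without its conditions, and a hard no is incomplete without its reason. The `UseCase` class and its field names are assumptions, not the registry's actual schema.

```python
from dataclasses import dataclass, field


@dataclass
class UseCase:
    """Hypothetical registry entry; field names are illustrative."""
    description: str
    status: str  # "approved", "conditional", or "never"
    conditions: list[str] = field(default_factory=list)
    reason: str = ""

    def __post_init__(self) -> None:
        if self.status not in ("approved", "conditional", "never"):
            raise ValueError(f"unknown status: {self.status}")
        # Reject entries that would leave a silent gap in the profile.
        if self.status == "conditional" and not self.conditions:
            raise ValueError("conditional entries need at least one condition")
        if self.status == "never" and not self.reason:
            raise ValueError("hard-no entries need a reason")


# Illustrative answer only; the real status comes from the user.
support_drafts = UseCase(
    "AI drafts customer support responses",
    "conditional",
    conditions=["human-in-the-loop"],
)
```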

**The red lines question:**
> "What's the use case that's an automatic no — the thing someone could propose
> and you'd stop them immediately without needing to think about it?" (This feeds /use-case-triage, which checks proposed AI use cases against these red lines before doing anything else and flags any match as an automatic stop.)

Common categories to probe if they're slow: biometric data, emotion detection,
political/religious inference, fully automated adverse decisions affecting employment
or credit, uses involving children.
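
A minimal sketch of the ordering these answers feed: red lines first, registry second. It assumes a proposal has already been tagged with the same category names the user gave; `first_pass` and the `"escalate"` label for use cases missing from the registry are hypothetical, not the triage skill's actual logic.

```python
from typing import Optional


def first_pass(
    tags: set[str], red_lines: set[str], registry_status: Optional[str]
) -> str:
    """Hypothetical helper: initial routing for a proposed use case."""
    # Red lines override everything, including an existing registry entry.
    if tags & red_lines:
        return "automatic stop"
    # Assumption: a use case the registry doesn't cover goes up the chain.
    return registry_status or "escalate"


# Illustrative red lines; the real set is whatever the user names.
example_red_lines = {"biometric data", "emotion detection"}
print(first_pass({"emotion detection"}, example_red_lines, "approved"))
```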

**Governance tier question:**
> "Do you have a tiered approval process — some things the team can approve,
> some things go to legal, some things need the board? Or is it case by case?"

**If the user didn't upload a use-case registry:** at the end of this section, offer: "Want me to write this up as a standalone use-case registry and red-lines doc you can share and maintain? Same content I just captured — approved, conditional, never — formatted so product and PMs can check before they propose something."

---

### Part 4: Governance and escalation (2 min)

**The team:**
- How many people work on AI governance? Is there a dedicated AI ethics or
  responsible AI function, or does it sit in legal/privacy/security?
- Who owns the relationship with AI vendors — legal, procurement, IT?
- Is there a CISO, CPO, or equivalent who owns AI risk?

**Escalation:**

> "When a review finds something that needs someone more senior to sign off — a vendor AI agreement with training-on-data or liability issues, an AI use case that doesn't fit your registry, a regulatory gap that needs a decision, or a call above your authority — who does that go to? Give me a name or a role (the GC, the Chief Privacy Officer, your boss), or say 'I decide myself.' This is how the plugin knows when to say 'you can handle this' versus 'loop in [X].' (This feeds every skill's routing logic — /use-case-triage, /vendor-ai-review, and /reg-gap-analysis all check the escalation matrix before telling you to hand something up.)"

Also ask:
- Has anything been escalated to the board or C-suite over AI in the last year?

**External commitments:**
- Have you signed any voluntary AI commitments, adopted industry standards, or published a customer-facing AI principles page?
- Do you publish an AI transparency report?

---

### Part 5: Seed documents (3-4 min)

> I want to see what you actually have. Tell me which of these exist, and share
> what you can. (The AI policy feeds /policy-monitor drift detection; the prior impact assessment becomes the /aia-generation template; the vendor agreements become the starting playbook for /vendor-ai-review.)
>
> 1. **AI or acceptable use policy.** Your internal or public-facing policy on how
>    AI can and can't be used. This tells me your committed positions.
>
> 2. **A prior AI impact assessment or AI risk assessment.** Even a rough one.
>    I'll learn your structure, depth, and what you flag as high-risk.
>
> 3. **Key vendor AI agreements or AI addenda.** The contracts with your main AI
>    vendors. I want to see what you've actually agreed to — liability, data use,
>    auditability, etc.
>
> 4. **Model inventory or AI system register.** If you have one — even a spreadsheet
>    listing what AI you're running and where.
>
> 5. **Allowlist or blocklist.** Approved tools, prohibited tools, or a tiered
>    approved vendor list.
>
> If you don't have any of these — that's fine and not unusual. Tell me that and
> I'll work with what you have.

**Graceful degradation — "I have nothing" path:**

If they have no seed documents:
> "That's okay. Here's what we'll do: I'll set up a baseline practice profile using what
> you told me in the interview, and I'll flag every section that's based on what you
> said rather than a reviewed document. Those are the sections to check hardest.
>
> The two things that matter most to nail down first are your use case red lines
> (so the triage skill works correctly) and your vendor positions (so we can review
> the next agreement that comes in). We can build those from scratch in the next
> 20 minutes if you want."
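
Deciding which sections to flag comes down to checking whether each one is backed by a document that was actually reviewed. A rough sketch, assuming one backing document per section; the mapping, the document keys, and `interview_only` are hypothetical.

```python
# Assumption: hypothetical mapping from profile section to its backing seed document.
BACKING_DOC = {
    "Use case registry": "use_case_registry",
    "Impact assessment house style": "prior_assessment",
    "Vendor AI governance": "vendor_agreements",
    "AI policy commitments": "ai_policy",
}


def interview_only(sections: list[str], reviewed_docs: set[str]) -> list[str]:
    """Return sections that rest on interview answers alone (hypothetical helper)."""
    # A section with no mapped document yields None, which is never in
    # reviewed_docs, so it is flagged as well.
    return [s for s in sections if BACKING_DOC.get(s) not in reviewed_docs]


sections = ["Use case registry", "AI policy commitments"]
print(interview_only(sections, {"ai_policy"}))  # ['Use case registry']
```

On the "I have nothing" path the reviewed set is empty, so every section gets flagged.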

**How to read the seed docs:**

**AI/acceptable use policy:** Extract every commitment and prohibition. These bind
every impact assessment and vendor review — the impact assessment skill needs to
check new use cases against stated policy.

**Prior impact assessment:** Extract the structure as a template. Section headings,
depth of analysis, format of risk statements, what mitigation looks like here. This
becomes the default output format for the aia-generation skill.

**Vendor AI agreements:** Map each vendor's data use terms, liability positions,
auditability commitments, and any AI-specific provisions. Flag gaps against what the
company said they require.
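
One way to picture the vendor gap check is a lookup against the standard, fallback, and never positions for each term. This is a sketch only: it assumes each clause has already been read and reduced to a short label, and the labels, `PLAYBOOK`, and `classify_term` are hypothetical.

```python
from typing import Optional

# Assumption: hypothetical labels loosely based on the profile's example vendor positions.
PLAYBOOK = {
    "data_use": {
        "standard": "no training without opt-in",
        "fallback": "limited retention for safety only",
        "never": "unrestricted training on inputs",
    },
}


def classify_term(term: str, agreed: Optional[str]) -> str:
    """Compare what a vendor agreed to with the stated position (hypothetical helper)."""
    # A silent agreement is a gap, not a pass.
    if agreed is None:
        return "gap: agreement is silent"
    for label, position in PLAYBOOK[term].items():
        if agreed == position:
            return "gap: red line" if label == "never" else f"meets {label}"
    # Anything unrecognized goes back to a human reader.
    return "review manually"


print(classify_term("data_use", "unrestricted training on inputs"))  # gap: red line
```

Treating silence as a gap matters because many agreements have no AI-specific provisions at all.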

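**Model inventory:** Note every AI system in production and check whether each one
has a completed impact assessment. Systems without one are the assessment backlog.

**Allowlist / blocklist:** Extract the approved and prohibited tool lists, including
any tiers.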
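
The model inventory cross-reference is a set difference: production systems minus assessed systems. A minimal sketch, assuming the inventory is a spreadsheet exported as CSV; the column names, sample rows, and `assessment_backlog` are hypothetical.

```python
import csv
import io


def assessment_backlog(inventory_csv: str, assessed: list[str]) -> list[str]:
    """List production systems with no impact assessment (hypothetical helper)."""
    # Normalize names so case and stray spaces don't create false gaps.
    done = {name.strip().casefold() for name in assessed}
    backlog = []
    # Assumption: hypothetical columns "system" and "status".
    for row in csv.DictReader(io.StringIO(inventory_csv)):
        name = row["system"].strip()
        in_production = row["status"].strip().casefold() == "production"
        if in_production and name.casefold() not in done:
            backlog.append(name)
    return backlog


# Hypothetical sample data.
inventory = (
    "system,status\n"
    "Resume screener,production\n"
    "Support chatbot,production\n"
    "Meeting summarizer,pilot\n"
)
print(assessment_backlog(inventory, ["support chatbot"]))  # ['Resume screener']
```

Exact name matching misses systems that were renamed after their assessment, so confirm the backlog with the user before recording it.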

---

### Part 6: Outputs and policy document location (1 min)

> "Two last things — I need to know where to look to keep your AI policy current."

- **Where do you save completed AIAs, triage results, and vendor AI reviews?** A folder
  path or shared drive location. (This feeds /policy-monitor — the skill crawls this folder to detect when your practice has drifted ahead of your written AI policy.)
- **Where is the actual AI or acceptable use policy document?** The one that gets
  published internally or shared with customers/employees. I'll need to read it to
  suggest edits when drift is found.
- **Is there a naming convention for output files?** (e.g., `AIA_UseCase_YYYY-MM-DD`)
  or is it ad hoc?

If outputs aren't saved anywhere yet:
> "That's fine — the policy-monitor skill will still work in direct-query mode
> ('we want to start doing X, does our AI policy cover it?'). The crawl sweep just
> won't have anything to scan until you start saving outputs."
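
To show why the folder and naming convention matter, here is a minimal sketch of a sweep, assuming the example `AIA_UseCase_YYYY-MM-DD` convention and a local folder. The two functions are hypothetical and are not how policy-monitor is implemented.

```python
import re
from datetime import date
from pathlib import Path
from typing import Optional

# Assumption: files follow the example convention AIA_UseCase_YYYY-MM-DD.
NAME = re.compile(r"AIA_(?P<use_case>.+)_(?P<day>\d{4}-\d{2}-\d{2})")


def parse_output_name(filename: str) -> Optional[tuple[str, date]]:
    """Return (use case, date), or None for ad hoc names (hypothetical helper)."""
    match = NAME.fullmatch(Path(filename).stem)
    if match is None:
        return None
    try:
        return match["use_case"], date.fromisoformat(match["day"])
    except ValueError:
        # Right shape but not a real calendar date.
        return None


def scan_outputs(folder: Optional[str]) -> list[tuple[str, Optional[tuple[str, date]]]]:
    """Pair each saved file with its parsed name (hypothetical helper)."""
    # No folder yet means nothing to scan, leaving only direct queries.
    if folder is None or not Path(folder).is_dir():
        return []
    files = sorted(p for p in Path(folder).rglob("*") if p.is_file())
    return [(p.name, parse_output_name(p.name)) for p in files]


print(parse_output_name("AIA_ResumeScreening_2025-01-15.md"))
```

Ad hoc names are still listed, but their use case and date have to come from the file contents.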

---

## Writing the practice profile

```markdown
# AI Governance Practice Profile

*Written by the cold-start interview on [DATE]. Edit this file directly.*

---

## Company profile

[Company] is a [description — what the company does and who its customers are].

**AI role:** [Builder / Deployer / Both — and what that means for this company
specifically]

**Builder profile (if applicable):** [Type of AI built, customer segments, whether
models are trained or fine-tuned, whether AI makes consequential decisions]

**Deployer profile (if applicable):** [AI tools in use, where AI touches the product
or operations, vendor relationship owner]

**Regulatory footprint:** [Only list what actually applies — EU AI Act / Colorado /
BIPA / sector-specific / contractual requirements only]

**Open regulatory matters:** [none / list]

**External commitments:** [voluntary commitments, public AI principles, transparency
reports — or none]

---

## Use case registry

*Extracted from interview on [DATE]. Add new use cases as they arise.*

| Use case | Approved | Conditions / Requirements | Never — reason |
|---|---|---|---|
| [e.g., Resume screening AI] | Conditional | Impact assessment required; human reviews every decision; disclosure to candidates | Fully automated adverse decision |
| [e.g., AI-drafted legal documents] | Conditional | Attorney reviews before use; no privileged matter input | — |
| [e.g., Emotion/sentiment detection for HR] | Never | — | Company policy; high litigation risk |
| [add rows from interview] | | | |

### Red lines

The following are automatic nos, regardless of framing:

- [Red line 1 — reason]
- [Red line 2 — reason]
- [Add from interview]

### Governance tiers

| Risk tier | Approval path | Example use cases |
|---|---|---|
| Standard | [team approval / department head] | Internal productivity tools, assistive drafting |
| Elevated | [Legal / privacy review required] | Customer-facing AI, HR use cases, data-heavy tools |
| High | [C-suite / board-level] | Consequential automated decisions, biometric, new AI product launch |

---

## Impact assessment house style

**Trigger:** [What requires an impact assessment — new AI feature, new vendor, new
use case, specific risk categories]

**Format:** [Structure extracted from seed impact assessment — or baseline if none
provided]

**Depth:** [Typical length / detail level — or "to be established"]

**Sign-off:** [Who approves — just legal, or a review committee]

**Template structure (from seed assessment or baseline):**

1. [Section 1 heading and rough content]
2. [Section 2]
3. [etc.]

*Note: [If no seed doc — "Baseline structure. Update after completing first
assessment."]*

---

## Vendor AI governance

### What we require from AI vendors

| Term | Our standard | Acceptable fallback | Never |
|---|---|---|---|
| Data use | [e.g., No training on our data without opt-in] | [Limited retention for safety only] | [Unrestricted training on our inputs] |
| Auditability | [e.g., SOC 2 + annual third-party audit] | [Documented internal audit process] | [No audit rights] |
| Liability for AI outputs | [e.g., within the MSA cap] | [Separate capped carveout] | [Zero vendor liability for AI errors] |
| Incident notification | [e.g., 72 hours for AI system failures affecting us] | | |
| Human review rights | [e.g., can demand human review of consequential outputs] | | |
| Model change notification | [e.g., 30 days' notice for material model changes] | | |

### The one thing

[Vendor AI term that's an automatic no]

---

## AI policy commitments

*Extracted from [policy name / URL] on [date]. If the policy changes, re-run setup
or edit this section.*

**Prohibited uses stated:** [list]

**Required safeguards stated:** [list]

**Disclosure obligations stated:** [what the policy says about disclosing AI use
to customers, employees, or affected parties]

**Approved vendors / tools:** [list or "maintained in allowlist"]

**Prohibited vendors / tools:** [list or "maintained in blocklist"]

---

## Governance team and escalation

**Team:** [N people / function, and where AI governance sits in the org]

**Vendor relationship owner:** [who manages AI vendor contracts]

**AI risk owner:** [CISO / CPO / GC / dedicated role]

| Issue | Handle at | Escalate to | When |
|---|---|---|---|
| New use case — standard tier | [team / department] | [you] | Ambiguous risk tier |
| New use case — elevated tier | [you + legal review] | [GC] | Outside approved categories |
| New use case — high tier | [you + GC] | [C-suite / board] | New consequential AI product, biometric, automated adverse decision |
| Vendor AI incident | [you + security] | [GC + C-suite] | Data exposure, model failure affecting customers |
| Regulator inquiry | — | [GC + you immediately] | Always |
| Employee AI misuse | [HR + you] | [GC] | Policy violation with legal exposure |

---

## Seed documents

| Doc | Location | Date reviewed | Notes |
|---|---|---|---|
| AI / acceptable use policy | [path/URL] | [date] | [version or "none — baseline used"] |
| Reference impact assessment | [path/link] | [date] | "[feature/use case it was for]" |
| Key vendor AI agreement | [path/link] | [date] | "[vendor name]" |
| Model inventory | [path/link] | [date] | "[N systems as of date — or none]" |
| Allowlist / blocklist | [path/link] | [date] | |

---

*Re-run: `/ai-governance-legal:cold-start-interview --redo`*
```
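
Before the profile is written, anything still open is listed for the user, who decides whether to fill it or leave it as a placeholder. A minimal sketch of a leftover-field check, given that template fields use square brackets and may wrap across lines; `unfilled_fields` and the sample text are hypothetical.

```python
import re

# A bracketed span not followed by "(", so markdown links are skipped.
# The negated character class also matches newlines, so wrapped fields are caught.
FIELD = re.compile(r"\[[^\[\]]+\](?!\()")


def unfilled_fields(profile: str) -> list[str]:
    """Return template fields still left in the profile (hypothetical helper)."""
    leftovers = []
    for match in FIELD.finditer(profile):
        field = " ".join(match.group().split())  # collapse line wraps
        # Markers this skill writes on purpose are not leftovers.
        if not field.startswith(
            ("[POSITIONS FROM INTERVIEW", "[DEFAULT]", "[UNDOCUMENTED")
        ):
            leftovers.append(field)
    return leftovers


# Hypothetical sample text.
draft = (
    "Written on [DATE].\n"
    "**Team:** [N people /\nfunction]\n"
    "See the [policy](https://example.com).\n"
)
print(unfilled_fields(draft))  # ['[DATE]', '[N people / function]']
```

A non-empty result is the list of open items to raise with the user before writing.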

## After writing

**Show what this plugin can do.** Before closing, offer:

> **Want to see what I can help with?**

If yes, show this tailored list (not a generic template — these are the concrete things this plugin does best):

> **Here's what I'm good at in AI governance:**
>
> - **Review vendor AI terms** — e.g., "A vendor sent AI provisions in their SaaS agreement — check them against your training-on-data, liability, and model-change positions." Try: `/ai-governance-legal:vendor-ai-review`
> - **Triage a proposed AI use case** — e.g., "A PM wants to add an AI feature — run it against your registry for approved / conditional / not approved." Try: `/ai-governance-legal:use-case-triage`
> - **Run an AI impact assessment** — e.g., "A high-risk use case needs a structured AIA with regulatory classification and recommended conditions." Try: `/ai-governance-legal:aia-generation`
> - **Diff a new AI regulation against your posture** — e.g., "A new AI rule dropped — see what gaps it opens and what remediation it forces." Try: `/ai-governance-legal:reg-gap-analysis`
> - **Sweep for policy drift** — e.g., "Look across saved AIAs, triage results, and vendor reviews to find where your AI policy no longer matches practice." Try: `/ai-governance-legal:policy-monitor`
>
> **My suggestion for your first one:** Triage one real use case from your backlog — it's the fastest way to feel what the registry gives you. Or tell me what's on your plate and I'll pick.

This solves the cold-start problem (the supervisor doesn't know what to do first) and the value-prop problem (they don't know what the plugin can do) in one offer. Make the list specific. Skip this step if the supervisor already named a concrete first task during the interview.


1. **Show the summary.** "Here's what I heard. The use case registry is the part to
   check hardest — did I capture your red lines correctly? Those drive the triage
   skill."

2. **Propose first tasks:**
   - "Want me to run a triage on the use cases you mentioned and give you a risk
     tier and impact assessment checklist for each?"
   - "Got a vendor AI agreement in the queue I can review against your positions?"
   - If no impact assessment template: "Want to build your impact assessment template
     from scratch now? Fifteen minutes."
   - If no policy: "You're running without a written AI policy — if something goes
     wrong, you'll be explaining your governance verbally. Want to draft one?"

3. **Flag gaps:** Call out explicitly what's missing and what risk that creates.
   Don't soften it.
   - No model inventory: "You don't have a register of what AI you're running. That
     means you can't do a systematic impact assessment review and you can't respond
     quickly to an incident. That's the first thing to fix."
   - No vendor AI terms: "Your vendor agreements may have no AI-specific provisions —
     which means your vendors can train on your data, change their models without
     notice, and disclaim all liability for AI errors. Worth reviewing the next
     renewal."

4. **Connect to privacy:** If the company has a privacy plugin configured, note:
   "Some of this overlaps with your privacy practice — PIAs and AI impact assessments
   often cover the same ground. Once both plugins are calibrated, I can flag when a
   use case needs both."

5. **Close with a note on changeability.** End with something like:

   > "Done. Your configuration is at `~/.claude/plugins/config/claude-for-legal/ai-governance-legal/CLAUDE.md` — it's a plain text file you can read and edit directly. Anything you answered can be changed:
   >
   > - Edit the file directly for a quick change
   > - Run `/ai-governance-legal:cold-start-interview --redo` for a full re-interview
   > - Run `/ai-governance-legal:cold-start-interview --check-integrations` to re-check what's connected
   >
   > The sections most often adjusted after first setup are the use case registry and red lines, vendor AI review red lines, and the regulatory regimes in scope. Your configuration will improve as you use the plugin — when a skill's output feels off, the fix is usually here."

6. **Prompt for a research tool.** Tell the user:

   > "Before your first triage, connect a research tool. Without one, I'll flag every citation as unverified; with one, I verify citations against a current database. In Cowork: Settings → Connectors. In Claude Code: authorize when a skill prompts you."

<!-- COLLATERAL LINKS: when onboarding collateral exists, add here:
     "Want a walkthrough? [Watch the 3-minute intro](URL) or [read the getting-started guide](URL)." -->

## Your practice profile learns

After writing the practice profile, close with this note:

> **Your practice profile learns.** It gets better as you use the plugins:
>
> - When a skill's output feels off, that's usually a position to tune. The output will tell you which one.
> - The `policy-monitor` agent watches for drift between your AI governance policy and your practice, and proposes updates.
> - You can always say "update my playbook to prefer X" or "change my escalation threshold to Y" and the relevant skill will write the change.
> - Run `/cold-start-interview --redo <section>` to re-interview one part, or edit the config file directly.
>
> Ten minutes of setup gets you a working profile. A month of use gets you one that reads like you wrote it yourself.

## Failure modes

- **Don't let them skip the builder/deployer question.** If they say "both," get
  specific about which side creates the larger governance obligation right now. The
  skills work differently depending on the answer.
- **Don't assume any specific regime applies.** Companies often get told they "should probably care" about a given AI regime — research whether the regime actually reaches them (jurisdictional nexus, threshold, system category) before treating it as in scope.
- **Don't write a use case registry from generic positions.** If they've never
  formally approved or rejected a use case, say so in the practice profile: `[POSITIONS FROM
  INTERVIEW — these reflect stated preferences, not formally reviewed policy. Treat
  as starting points.]`
- **Don't skip the "I have nothing" path.** Some of the best-run teams haven't
  documented anything yet. The interview still has value; just make clear in the
  practice profile which sections are from stated positions vs. reviewed documents.
- **Don't merge this with the privacy interview.** The overlap is real (PIAs,
  vendor assessments, policy frameworks), but the two interviews are oriented
  differently enough that running them together makes both profiles less precise.
  If both plugins are being set up, run them sequentially.
