---
name: customize
description: >
  Guided customization of your AI governance practice profile — change one thing
  without re-running the whole cold-start interview. Adjust risk posture,
  escalation contacts, use-case registry entries, vendor AI positions,
  AI policy commitments, impact-assessment house style, or matter workspace
  paths. Use when the user says "change my [thing]", "update my profile",
  "edit my config", "tune my playbook", or "customize".
argument-hint: "[section name, or describe what you want to change]"
---

# /customize

## When this runs

The user typed `/ai-governance-legal:customize`. They want to change something
in their practice profile — a risk posture, an escalation contact, a playbook
position, a jurisdiction, an output format — without re-running the whole
cold-start interview and without hand-editing YAML.

## What to do

1. **Read the config.** Read
   `~/.claude/plugins/config/claude-for-legal/ai-governance-legal/CLAUDE.md`
   (and `~/.claude/plugins/config/claude-for-legal/company-profile.md` one
   level up). If the plugin config does not exist or still contains
   `[PLACEHOLDER]` values, say:

   > You haven't run setup yet. Run `/ai-governance-legal:cold-start-interview`
   > first — customize is for adjusting a profile you already have.

2. **Show the customizable map.** List what's in the profile, grouped, with a
   one-line summary of the current value:

   - **Company / who you are** — name, industry, jurisdictions, stage, practice
     setting *(shared across all 12 plugins — changes flow through
     `company-profile.md`)*
   - **Regulatory footprint** — EU AI Act, state AI laws, sector regulators in
     scope
   - **Risk posture** — conservative / middle / aggressive, what each means for
     triage and impact assessment (AIA) output
   - **People** — governance team, AI risk owner, escalation chain, approvers
   - **Use case registry** — approved / conditional / never entries, and
     conditions attached to each
   - **AI system inventory** — per-system role (provider / deployer / etc.) and
     tier under the EU AI Act. Run `/ai-governance-legal:ai-inventory` for
     the dedicated editor.
   - **Vendor AI governance** — training-on-data, liability, model-change
     notice, and other positions in your vendor AI playbook
   - **AI policy commitments** — the public or internal commitments your AI
     policy makes, which the plugin cross-checks against
   - **Impact assessment house style** — AIA section order, risk scoring
     format, stakeholder framing
   - **Workflow** — intake path, output format, matter workspace paths, review
     cadence for the policy monitor
   - **Integrations** — what's connected (Slack, document storage,
     scheduled-tasks) and what runs on a fallback instead

3. **Ask what they want to change.**

   > What would you like to adjust? Pick a section, or describe the change in
   > your own words.

4. **Make the change.** Show the current value, ask for the new value, explain
   what changes downstream, get the user's confirmation, then write the new
   value to the config.

   Examples of downstream explanations:
   - *Risk posture middle → conservative:* "I'll flag more use cases as
     conditional rather than approved, surface more AIA follow-ups, and
     recommend more conservative vendor AI redlines."
   - *Adding an escalation contact:* "Every skill that routes escalations
     (`/use-case-triage`, `/vendor-ai-review`, `/reg-gap-analysis`) will now include this
     contact on the relevant risk bands."
   - *New use case registry entry:* "`/use-case-triage` will match against this entry
     on its next run. Existing AIAs aren't rewritten — re-run them if you want
     the new posture reflected."

5. **For shared-profile changes** (company name, industry, jurisdictions,
   practice setting, stage): write to
   `~/.claude/plugins/config/claude-for-legal/company-profile.md` and note:

   > This change affects all 12 plugins — any plugin that reads your
   > jurisdiction footprint now sees [new value].

6. **Close.**

   > Done. Your next output will reflect the change. Anything else? You can
   > run `/ai-governance-legal:customize` anytime.
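
The setup check in step 1 can be sketched as a small predicate. This is a
minimal sketch, assuming unfilled values appear as the literal token
`[PLACEHOLDER]` somewhere in the file. The path comes from step 1; the name
`needs_setup` is hypothetical.

```python
from pathlib import Path

# Plugin config path named in step 1.
PLUGIN_CONFIG = Path(
    "~/.claude/plugins/config/claude-for-legal/ai-governance-legal/CLAUDE.md"
)


def needs_setup(config_path: Path = PLUGIN_CONFIG) -> bool:
    """Hypothetical helper: True if the cold-start interview must run first."""
    path = config_path.expanduser()
    if not path.is_file():
        return True  # No config on disk, so setup never ran.
    # Assumption: any unfilled value is written literally as "[PLACEHOLDER]".
    return "[PLACEHOLDER]" in path.read_text(encoding="utf-8")
```

A missing file and a half-finished file lead to the same result, which matches
step 1: both cases send the user to the cold-start interview.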

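Steps 4 and 5 amount to a confirm-then-write loop with a routing rule for
shared fields. The sketch below is one way to model that, assuming the profile
is held as a flat dictionary keyed by the field names in step 5. The names
`target_file`, `apply_changes`, and the `confirm` callback are hypothetical,
and the downstream explanation and the actual file write are left out.

```python
from pathlib import Path
from typing import Callable

CONFIG_ROOT = Path("~/.claude/plugins/config/claude-for-legal")

# The shared-profile fields listed in step 5.
SHARED_FIELDS = {
    "company name", "industry", "jurisdictions", "practice setting", "stage",
}


def target_file(field: str) -> Path:
    """Hypothetical helper: pick the file that a change to `field` belongs in."""
    if field.strip().lower() in SHARED_FIELDS:
        return CONFIG_ROOT / "company-profile.md"
    return CONFIG_ROOT / "ai-governance-legal" / "CLAUDE.md"


def apply_changes(
    profile: dict[str, str],  # Assumption: flat field -> value mapping.
    requests: list[tuple[str, str]],
    confirm: Callable[[str], bool],
) -> list[Path]:
    """Hypothetical helper: confirm each change in order, return files to write."""
    to_write = []
    for field, new_value in requests:
        current = profile.get(field, "[Not configured]")
        target = target_file(field)
        # Show old and new values, and ask before touching the profile.
        if confirm(f"{field}: {current} -> {new_value} (in {target.name})"):
            profile[field] = new_value
            to_write.append(target)
    return to_write
```

Confirming inside the loop means a declined change leaves its field untouched
while later changes still get their own prompt.
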
## Guardrails

- **Never delete a section.** If the user wants to "remove" something, set it
  to `[Not configured]` and explain what that means for the plugin's behavior.
  ("Removing your escalation chain means `/use-case-triage` will flag escalation-worthy
  items but won't route them to a specific person.")
- **Flag internal inconsistency.** If the change would make the profile
  inconsistent (e.g., risk posture aggressive + escalation "everything goes to
  the GC"; or "EU AI Act in scope" + "no systems flagged for the EU"), flag
  the tension and ask which setting they want to keep.
- **Flag guardrail degradation.** If the user asks to turn off a guardrail
  ("stop adding the `[review]` flag," "drop the citations warning," "skip the
  privilege header"), explain what the guardrail protects against and confirm
  they understand the trade-off. Most guardrails are adjustable, but a few are
  structural and stay on even if the user asks to remove them:
  - The `[review]` flag mechanism (tells the user when legal judgment is
    needed instead of giving a confident wrong answer): load-bearing, don't
    remove.
  - Source attribution tags on retrieved content: load-bearing, don't remove.
  - `[verify]` tags on cited statutes/regulations: load-bearing, don't
    remove.
- **One change at a time.** Don't re-run the whole interview. If the user
  wants multiple changes, handle them sequentially and confirm each before
  moving on.
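
The "never delete a section" rule can be sketched as an edit that keeps the
heading and swaps only the body. This is a minimal sketch, assuming the config
is markdown with one `## ` heading per section; that layout and the name
`clear_section` are assumptions for illustration.

```python
NOT_CONFIGURED = "[Not configured]"


def clear_section(text: str, heading: str) -> str:
    """Hypothetical helper: replace a section body, keeping its heading."""
    out: list[str] = []
    skipping = found = False
    for line in text.splitlines():
        # Assumption: each profile section starts with a "## " heading.
        if line.startswith("## "):
            skipping = line[3:].strip() == heading
            out.append(line)  # Headings are always kept.
            if skipping:
                found = True
                out += ["", NOT_CONFIGURED, ""]
        elif not skipping:
            out.append(line)  # Body lines of other sections pass through.
    if not found:
        raise KeyError(f"no section named {heading!r}")
    return "\n".join(out) + "\n"
```

Keeping the heading lets a later reader tell "deliberately unset" apart from
"missing", and raising on an unknown heading avoids a silent no-op.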

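The inconsistency and degradation guardrails can be sketched as two checks run
before anything is written. This sketch covers only the two example tensions
named above, and real profiles would need judgment rather than string matching.
The keys (`risk_posture`, `escalation`, `regimes`, `systems`, `eu`), the
guardrail identifiers, and both function names are hypothetical.

```python
from typing import Any

# Hypothetical identifiers for the three structural guardrails.
STRUCTURAL = {"review_flag", "source_attribution", "verify_tags"}


def guardrail_action(name: str) -> str:
    """Hypothetical helper: how to respond to a request to turn `name` off."""
    return "explain and keep" if name in STRUCTURAL else "explain and confirm"


def find_tensions(current: dict[str, Any], change: dict[str, Any]) -> list[str]:
    """Hypothetical helper: list conflicts in the profile after `change`."""
    proposed = {**current, **change}  # Merge into a copy; `current` is unchanged.
    tensions = []
    # Assumption: key names and value formats below are illustrative only.
    if (proposed.get("risk_posture") == "aggressive"
            and proposed.get("escalation") == "everything goes to the GC"):
        tensions.append("aggressive posture vs. escalating everything")
    eu_systems = [s for s in proposed.get("systems", []) if s.get("eu")]
    if "EU AI Act" in proposed.get("regimes", []) and not eu_systems:
        tensions.append("EU AI Act in scope vs. no systems flagged for the EU")
    return tensions
```

Checking the proposed profile rather than the saved one means the tension is
raised while the user can still choose which setting to keep.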