---
name: matter-workspace
description: >
  Manage matter workspaces — new, list, switch, close, or detach (practice-level).
  File-management logic for keeping one client or engagement's context separate
  from every other. Use when working across multiple clients or matters, when the
  user says "new matter", "switch matter", "list matters", "close matter", or when
  any substantive skill needs to know which matter it's working in.
argument-hint: "<new | list | switch | close | none> [slug]"
---

# /matter-workspace

Practitioners work across multiple clients and matters. A matter workspace keeps one client or engagement's context separate from every other. This skill manages those workspaces.

## Subcommands

- `/ai-governance-legal:matter-workspace new <slug>` — create a new matter workspace, run a short intake, write `matter.md`
- `/ai-governance-legal:matter-workspace list` — list matters with status and active flag
- `/ai-governance-legal:matter-workspace switch <slug>` — set the active matter
- `/ai-governance-legal:matter-workspace close <slug>` — archive a matter (move to `~/.claude/plugins/config/claude-for-legal/ai-governance-legal/matters/_archived/`, never delete)
- `/ai-governance-legal:matter-workspace none` — detach from any active matter, work at practice-level only

## Instructions

1. Read `~/.claude/plugins/config/claude-for-legal/ai-governance-legal/CLAUDE.md` — confirm the `## Matter workspaces` section is populated. If `Enabled` is `✗`, tell the user: "Matter workspaces are off — you're configured as an in-house practice with one client, so the plugin works from practice-level context automatically. If you actually work across multiple clients, re-run `/ai-governance-legal:cold-start-interview --redo` and select a private-practice setting. Otherwise, you don't need `/matter-workspace` at all." Don't error — the disabled state is the expected one for in-house users.
2. Follow the detailed steps under `## Subcommand logic` below.
3. Dispatch on the first token of `$ARGUMENTS`:
   - `new` → run the intake interview, write `~/.claude/plugins/config/claude-for-legal/ai-governance-legal/matters/<slug>/matter.md`, seed `history.md` and `notes.md`.
   - `list` → enumerate `~/.claude/plugins/config/claude-for-legal/ai-governance-legal/matters/*/matter.md`, print a table, mark the active matter.
   - `switch` → update the `Active matter:` line in the practice-level CLAUDE.md.
   - `close` → log the close date in `history.md`, then move `~/.claude/plugins/config/claude-for-legal/ai-governance-legal/matters/<slug>/` to `~/.claude/plugins/config/claude-for-legal/ai-governance-legal/matters/_archived/<slug>/`.
   - `none` → set `Active matter:` to `none — practice-level context only`.
4. Show the user what will change and get confirmation before writing.
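
The first-token dispatch can be sketched as follows. This is a minimal sketch; the names `NEEDS_SLUG` and `parse_arguments` are hypothetical.

```python
from typing import Optional, Tuple

# Hypothetical table: subcommand -> whether it requires a slug.
NEEDS_SLUG = {"new": True, "list": False, "switch": True, "close": True, "none": False}


def parse_arguments(arguments: str) -> Tuple[str, Optional[str]]:
    """Hypothetical helper: split $ARGUMENTS into (subcommand, slug or None)."""
    tokens = arguments.split()
    if not tokens or tokens[0] not in NEEDS_SLUG:
        raise ValueError("usage: <new | list | switch | close | none> [slug]")
    command = tokens[0]
    if not NEEDS_SLUG[command]:
        return command, None
    if len(tokens) < 2:
        raise ValueError(f"`{command}` needs a slug")
    return command, tokens[1]
```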

## Notes

- The skill never reads across matters unless `Cross-matter context` is `on` in the practice-level CLAUDE.md and the user explicitly asks for a cross-matter view.
- Archiving is not deletion — closed matters remain readable for retention/conflicts purposes.
- Slugs are lowercase with hyphens. If a slug is reused across archived and active, the archived one is preserved under `_archived/<slug>/`.

---

Multi-client practitioners (private practice: solo, small firm, large firm) work across many matters. Context from one must not leak into another. This skill is the thin file-management layer that keeps them separate.

**Default state is off.** In-house users don't need matter workspaces; they run at practice-level only. Matter workspaces turn on at cold-start for private-practice users, or by editing `## Matter workspaces` in the practice-level CLAUDE.md. If `Enabled` is `✗`, this skill runs no subcommand; step 1 of the instructions above explains the disabled state and suggests `/ai-governance-legal:cold-start-interview --redo` for users who actually need matter isolation.

## Storage layout

All matter data lives under:

```
~/.claude/plugins/config/claude-for-legal/ai-governance-legal/
├── CLAUDE.md                       # practice-level profile
└── matters/
    ├── <slug>/
    │   ├── matter.md               # client, counterparty, matter type, key facts, overrides
    │   ├── history.md              # dated log of events, decisions, drafts, reviews
    │   ├── notes.md                # free-form working notes
    │   └── outputs/                # skill outputs for this matter (optional subfolder)
    └── _archived/
        └── <slug>/                 # closed matters — readable but not active
```

Slugs are lowercase with hyphens. Examples: `acme-msa-2026`, `zenith-renewal`, `vendor-xyz-nda`.
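
One way to check the slug rule before it becomes a folder name is a single pattern. This is a minimal sketch that allows lowercase letters, digits (as in `acme-msa-2026`), and hyphens; `SLUG` and `is_valid_slug` are hypothetical names.

```python
import re

# Lowercase letters, digits, and hyphens.
SLUG = re.compile(r"[a-z0-9-]+")


def is_valid_slug(slug: str) -> bool:
    """Hypothetical helper: True only if the whole string matches the pattern."""
    return SLUG.fullmatch(slug) is not None
```

Because underscores, dots, and slashes fall outside the pattern, it also rejects `_archived` and path fragments such as `../zenith-renewal`.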

## Active matter is in the practice CLAUDE.md

The `Active matter:` line under `## Matter workspaces` in the practice-level CLAUDE.md is the single source of truth. Switching a matter edits that line. No separate state file.
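
Finding the active matter then amounts to reading that one line. This is a minimal sketch, assuming the line is plain text starting with `Active matter:` and appears once in the file; `DETACHED` and `active_matter` are hypothetical names.

```python
import re
from typing import Optional

# The detached value this skill writes (\u2014 is the dash character in it).
DETACHED = "none \u2014 practice-level context only"


def active_matter(claude_md: str) -> Optional[str]:
    """Hypothetical helper: return the active slug, or None when detached."""
    # Assumption: an unformatted line such as "Active matter: acme-msa-2026".
    match = re.search(r"^Active matter:[ \t]*(.+?)[ \t]*$", claude_md, re.MULTILINE)
    if match is None:
        raise ValueError("no 'Active matter:' line in CLAUDE.md")
    value = match.group(1)
    return None if value == DETACHED else value
```

Comparing against the full detached string, rather than a `none` prefix, keeps a slug like `none-such-nda` from being read as detached.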

## Subcommand logic

### `new <slug>`

1. Confirm that neither `matters/<slug>/` nor `matters/_archived/<slug>/` already exists. If either does, ask the user to pick a different slug.
2. Run the intake interview:
   - **Client** (the party we represent, or the internal business unit if in-house)
   - **Counterparty** (the other side — may be multiple)
   - **Matter type** (read the plugin's practice profile for typical categories; for ai-governance-legal: use case (internal) | vendor AI review | AIA | regulatory change | policy project | other)
   - **Confidentiality level** (standard | heightened | clean-team — heightened prompts extra care in cross-matter settings)
   - **Key facts** (2–5 sentences: what this matter is about, who the stakeholders are, what's at stake)
   - **Matter-specific overrides to the practice playbook** (e.g., "client requires 24-month LoL cap not 12", "counterparty is a strategic partner — relationship-preserving tone")
   - **Related matters** (slugs of any connected matters)
3. Write `matters/<slug>/matter.md` using the template below.
4. Seed `matters/<slug>/history.md` with a single "Opened" entry.
5. Create an empty `matters/<slug>/notes.md`.
6. Do **not** auto-switch to the new matter. Ask: "Want to switch to `<slug>` now? (`/ai-governance-legal:matter-workspace switch <slug>`)"
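
The file operations in these steps (everything except the interview) can be sketched as follows. This is a minimal sketch, assuming the intake has already produced the filled-in `matter.md` text and the slug is well formed; `create_matter` and its parameters are hypothetical.

```python
from datetime import date
from pathlib import Path


def create_matter(matters: Path, slug: str, matter_md: str, title: str, opened: date) -> Path:
    """Hypothetical helper: create matters/<slug>/ and seed its three files."""
    folder = matters / slug
    # Refuse a slug already used by an active or archived matter.
    if folder.exists() or (matters / "_archived" / slug).exists():
        raise FileExistsError(f"slug '{slug}' is taken; pick a different one")
    folder.mkdir(parents=True)
    # Assumption: matter_md is the template already filled in from the intake.
    (folder / "matter.md").write_text(matter_md, encoding="utf-8")
    # Seed history.md with the single "opened" entry.
    history = (
        f"# History: {title}\n\n"
        "Append-only event log. Most recent at top.\n\n---\n\n"
        f"## {opened.isoformat()} \u2014 Matter opened\n\n"
        f"Intake completed. Slug: `{slug}`. Status: active.\n"
    )
    (folder / "history.md").write_text(history, encoding="utf-8")
    (folder / "notes.md").touch()  # empty notes file
    return folder
```

The function never opens CLAUDE.md, so creating a matter cannot change which one is active.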

### `list`

Enumerate `matters/*/matter.md`. Read each file's front-matter or first few lines to extract status. Print a table:

| Slug | Client | Matter type | Status | Opened | Active |
|---|---|---|---|---|---|

Mark the active matter with `*`. List `matters/_archived/*/matter.md` under a separate "Archived" heading if any exist.
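
Building the table rows might look like this. It is a minimal sketch, assuming each `matter.md` follows the template in this file (bold `**Field:** value` lines and a `## Matter type` section); `field`, `matter_type`, and `table_rows` are hypothetical names.

```python
import re
from pathlib import Path
from typing import List, Optional


def field(text: str, name: str) -> str:
    """Hypothetical helper: value of a '**Name:** value' line, or ''."""
    match = re.search(rf"^\*\*{re.escape(name)}:\*\*[ \t]*(.*)$", text, re.MULTILINE)
    return match.group(1).strip() if match else ""


def matter_type(text: str) -> str:
    """Hypothetical helper: first non-heading line under '## Matter type', or ''."""
    match = re.search(r"^## Matter type\s+([^#\s].*)$", text, re.MULTILINE)
    return match.group(1).strip() if match else ""


def table_rows(folder: Path, active: Optional[str] = None) -> List[str]:
    """Hypothetical helper: one Markdown row per <folder>/*/matter.md."""
    if not folder.is_dir():
        return []
    rows = []
    for path in sorted(folder.glob("*/matter.md")):
        text = path.read_text(encoding="utf-8")
        slug = path.parent.name  # assumption: folder name equals the slug
        cells = [slug, field(text, "Client"), matter_type(text),
                 field(text, "Status"), field(text, "Opened"),
                 "*" if slug == active else ""]
        rows.append("| " + " | ".join(cells) + " |")
    return rows
```

The one-level glob on `matters/` does not reach `_archived/<slug>/matter.md`, so the archived section needs a second call such as `table_rows(matters / "_archived")`.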

### `switch <slug>`

1. Confirm `matters/<slug>/matter.md` exists. If not, offer `/ai-governance-legal:matter-workspace new <slug>`.
2. Edit the `Active matter:` line in the practice-level CLAUDE.md to `Active matter: <slug>`.
3. Show the user the `matter.md` summary so they can confirm they're on the right matter.
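
These three steps can be sketched as one function. It is a minimal sketch, assuming `root` is the plugin config folder, the slug is well formed, the user has already confirmed the write, and `Active matter:` is a plain line; `switch_matter` is a hypothetical name.

```python
import re
from pathlib import Path


def switch_matter(root: Path, slug: str) -> str:
    """Hypothetical helper: set the active matter and return its matter.md text."""
    matter_md = root / "matters" / slug / "matter.md"
    if not matter_md.is_file():
        raise FileNotFoundError(f"no matter '{slug}'; offer `new {slug}` instead")
    profile = root / "CLAUDE.md"
    # Assumption: one plain "Active matter:" line; rewrite only that line.
    text, count = re.subn(
        r"^Active matter:.*$",
        lambda _: f"Active matter: {slug}",
        profile.read_text(encoding="utf-8"),
        count=1,
        flags=re.MULTILINE,
    )
    if count == 0:
        raise ValueError("no 'Active matter:' line in CLAUDE.md")
    profile.write_text(text, encoding="utf-8")
    return matter_md.read_text(encoding="utf-8")  # caller summarizes this for the user
```

A closed matter fails the existence check, since its files now live under `_archived/`.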

### `close <slug>`

1. Confirm `matters/<slug>/` exists.
2. Add a "Closed" entry with today's date to `matters/<slug>/history.md`, above the existing entries (the log is most recent first).
3. Move `matters/<slug>/` → `matters/_archived/<slug>/`.
4. If the closed matter was the active matter, set `Active matter:` to `none — practice-level context only`.
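
A sketch of the close sequence follows, assuming `root` is the plugin config folder, `history.md` follows the seed format (a `---` rule, then entries with the most recent at top), and `Active matter:` is a plain line. `close_matter`, `DETACHED`, the entry's heading format, and the check for an existing archive folder are assumptions for illustration.

```python
import re
from datetime import date
from pathlib import Path

DETACHED = "none \u2014 practice-level context only"


def close_matter(root: Path, slug: str, closed: date) -> Path:
    """Hypothetical helper: log the close, archive the folder, detach if active."""
    source = root / "matters" / slug
    target = root / "matters" / "_archived" / slug
    if not source.is_dir():
        raise FileNotFoundError(f"no matter '{slug}'")
    if target.exists():  # assumption: never overwrite an archived matter
        raise FileExistsError(f"'{slug}' is already archived")
    # Insert the entry right after the first '---' rule so it is the newest.
    history = source / "history.md"
    head, rule, entries = history.read_text(encoding="utf-8").partition("\n---\n")
    entry = f"\n## {closed.isoformat()} \u2014 Closed\n"  # assumed heading format
    history.write_text(head + rule + entry + entries, encoding="utf-8")
    # Move the folder; nothing is deleted.
    target.parent.mkdir(exist_ok=True)
    source.rename(target)
    # The pattern matches only if this slug was the active matter.
    profile = root / "CLAUDE.md"
    text = re.sub(
        rf"^Active matter: {re.escape(slug)}[ \t]*$",
        lambda _: f"Active matter: {DETACHED}",
        profile.read_text(encoding="utf-8"),
        flags=re.MULTILINE,
    )
    profile.write_text(text, encoding="utf-8")
    return target
```

Both existence checks run before any write, so a refused close leaves the matter untouched.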

### `none`

Confirm with the user, then set `Active matter:` in the practice-level CLAUDE.md to `none — practice-level context only`.
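
One way to support the confirmation is to compute the new text and a diff without writing anything. This is a minimal sketch, assuming a plain `Active matter:` line; `preview_detach`, `DETACHED`, and the use of a unified diff as the preview are illustrative choices.

```python
import difflib
import re
from typing import Tuple

DETACHED = "none \u2014 practice-level context only"


def preview_detach(claude_md: str) -> Tuple[str, str]:
    """Hypothetical helper: return (proposed text, diff to show the user)."""
    # Assumption: one plain "Active matter:" line.
    updated = re.sub(
        r"^Active matter:.*$",
        lambda _: f"Active matter: {DETACHED}",
        claude_md,
        count=1,
        flags=re.MULTILINE,
    )
    # n=0 drops context lines, so only the changed line appears.
    diff = difflib.unified_diff(
        claude_md.splitlines(), updated.splitlines(),
        fromfile="CLAUDE.md", tofile="CLAUDE.md (proposed)", n=0, lineterm="",
    )
    return updated, "\n".join(diff)
```

The caller writes the proposed text only after the user accepts the diff. An empty diff means there is nothing to change.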

## `matter.md` template

```markdown
[WORK-PRODUCT HEADER — per plugin config ## Outputs — differs by role; see `## Who's using this` in the practice-level CLAUDE.md]

# Matter: [Client] — [short description]

**Slug:** [slug]
**Opened:** [YYYY-MM-DD]
**Status:** active
**Confidentiality:** [standard / heightened / clean-team]

---

## Parties

**Client:** [name]
**Counterparty:** [name(s)]

## Matter type

[vendor MSA | customer agreement | NDA | SaaS subscription | amendment | renewal | other — with one-line rationale]

## Key facts

[2–5 sentences. What this matter is about. Who the stakeholders are. What's at stake. What makes it different from the default playbook.]

## Matter-specific overrides

*Any deviation from the practice-level playbook that applies to this matter and only this matter.*

- [e.g., "LoL cap: client requires 24 months, not house standard 12."]
- [e.g., "Tone: relationship-preserving — counterparty is a strategic partner."]
- [e.g., "Governing law: must be English law, not Delaware."]

## Related matters

- [slug — one line why related]

## Notes on confidentiality

[If heightened or clean-team, describe why. Who may see matter files. Whether cross-matter context is permissible even if globally on.]
```

## `history.md` seed

```markdown
# History: [Client] — [short description]

Append-only event log. Most recent at top.

---

## [YYYY-MM-DD] — Matter opened

Intake completed. Slug: `[slug]`. Status: active.
[Any initial context worth preserving beyond matter.md — e.g., "Opened in response to inbound MSA draft from [counterparty]."]
```

## Cross-matter context

The practice-level CLAUDE.md has a `Cross-matter context:` flag. When it's `off` (the default), a skill working in matter A **never reads** files in `matters/B/` for any other `B`. Period. This is the confidentiality guarantee the setting exists to provide.

When it's `on`, a skill may read files across matter folders only when the user explicitly asks it to (e.g., "compare our position on liability caps across the last five vendor matters"). Even when `on`, the default is to load only the active matter unless the user asks for a cross-matter view.
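
The two rules above can be expressed as a read guard. This is a minimal sketch: `may_read` and its parameters are hypothetical, it assumes archived matters count as other matters, and it does not model the stricter limits a matter's own confidentiality notes may impose.

```python
from pathlib import Path
from typing import Optional


def may_read(path: Path, matters: Path, active: Optional[str],
             cross_matter_on: bool, user_asked: bool) -> bool:
    """Hypothetical guard: may a skill working in `active` read `path`?"""
    try:
        # resolve() collapses '..' and symlinks before the comparison.
        parts = path.resolve().relative_to(matters.resolve()).parts
    except ValueError:
        return True  # outside matters/, so this rule does not apply
    if active is not None and parts[:1] == (active,):
        return True  # the active matter's own folder
    # Any other folder (assumption: including _archived/) needs both conditions.
    return cross_matter_on and user_asked
```

Resolving the path first matters: `matters/A/../B/notes.md` starts with the active folder's name but points at another matter.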

## What this skill does not do

- **Run a conflicts check.** Conflicts are the practitioner's/firm's job; the intake captures what the user declares.
- **Enforce retention.** Closing archives a matter; it does not delete. Retention policy is out of scope.
- **Auto-route outputs.** The substantive skill decides where to write; this skill tells it *which folder* is active, not what to put in it.
- **Decide whether cross-matter is appropriate.** It reads the flag and obeys.
