---
name: policy-monitor
description: >
  Keep the AI policy current with practice — weekly sweep of saved AIAs, triage
  results, and vendor reviews to find policy drift, or direct query for a proposed
  new AI practice. Use when user says "policy sweep", "does our AI policy cover
  this", "we want to start doing X — does the policy need updating", "run the
  policy monitor", or on a recurring schedule.
argument-hint: "[describe a proposed new AI practice — or omit / use --sweep for crawl mode]"
---

# /policy-monitor

**Sweep mode** (no argument or `--sweep`):
1. Read `~/.claude/plugins/config/claude-for-legal/ai-governance-legal/CLAUDE.md` → outputs folder path, AI policy document, last sweep date.
2. Use the framework below. Scan outputs folder for files since last sweep.
3. For each output: extract approved practices → diff against current policy commitments and use case registry.
4. Classify gaps: REQUIRED (policy contradicts current practice, or an approved use case affecting external parties has no coverage) vs ADVISABLE (policy silent or vague, but not in conflict).
5. For each gap: quote current policy, describe gap, draft suggested language.
6. Flag any use cases in outputs not yet added to the `~/.claude/plugins/config/claude-for-legal/ai-governance-legal/CLAUDE.md` registry.
7. Present results to the human. Only after acknowledgment, update `Last policy sweep` and `gaps_found` in `~/.claude/plugins/config/claude-for-legal/ai-governance-legal/CLAUDE.md`.

**Direct query mode** (with description argument):
1. Read `~/.claude/plugins/config/claude-for-legal/ai-governance-legal/CLAUDE.md` → current policy commitments, use case registry, actual policy document.
2. Parse proposed practice. Diff against policy: use case coverage, automation level, affected parties, disclosure, vendor data use, oversight.
3. Output: covered / missing / conflicting + suggested language for each gap + registry entry if needed + timing recommendation.

**Recurring runs:**
Set up a recurring reminder in your own scheduler to run `/ai-governance-legal:policy-monitor` weekly. Scheduled execution requires a scheduled-tasks integration, which is not bundled with this plugin.

```
/ai-governance-legal:policy-monitor
/ai-governance-legal:policy-monitor "We want to use AI to automatically flag expense reports for review"
```

---

## Purpose

An AI policy drifts from practice faster than almost any other policy document: the
field moves quickly, use cases multiply, and each approved AIA or triage result
adds a commitment the policy may not yet reflect. An AIA approves
a new AI use case with a human-oversight condition. A vendor AI agreement permits
data processing the policy doesn't mention. A triage result marks a new category
of deployment as conditional with a disclosure requirement. The policy sits there
unchanged.

This skill catches the drift — either by crawling the outputs folder weekly, or by
answering the direct question: "we're about to start doing X, what does that mean
for our AI policy?"

Both modes produce the same kind of output: here's the gap, here's the suggested language.

---

## Load current state

Read `~/.claude/plugins/config/claude-for-legal/ai-governance-legal/CLAUDE.md`:
- `## AI policy commitments` — commitments extracted from the published policy
- `## Use case registry` — approved, conditional, and never use cases
- `## Outputs` — outputs folder path, AI policy document location, last sweep date

If `## Outputs` contains `[PLACEHOLDER]`:
> "Outputs aren't configured yet. I can still run a direct-query check — describe
> what you're planning to do and I'll diff it against your current AI policy. To
> enable the crawl sweep, run `/ai-governance-legal:cold-start-interview` and provide the outputs
> folder path."

Read the actual AI or acceptable use policy document from the path in `## Outputs`
→ **AI policy document**. The commitments in `~/.claude/plugins/config/claude-for-legal/ai-governance-legal/CLAUDE.md` are a summary; the actual
document is authoritative for suggesting edits.
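The config read and the placeholder check can be sketched as below. This is a minimal
illustration, assuming each config section starts with a level-2 Markdown heading; the
helper names `read_section` and `sweep_is_configured` are hypothetical, and treating a
missing `## Outputs` section as unconfigured is an added assumption.

```python
import re


def read_section(config_text: str, heading: str) -> str:
    """Hypothetical helper: return the body under '## heading', or '' if absent."""
    # Assumption: a section runs until the next level-2 heading or end of file.
    pattern = rf"^## {re.escape(heading)}[ \t]*\n(.*?)(?=^## |\Z)"
    match = re.search(pattern, config_text, flags=re.MULTILINE | re.DOTALL)
    return match.group(1).strip() if match else ""


def sweep_is_configured(config_text: str) -> bool:
    """Hypothetical helper: True when '## Outputs' exists and has no placeholder."""
    outputs = read_section(config_text, "Outputs")
    # Assumption: a missing or empty section counts as not configured.
    return bool(outputs) and "[PLACEHOLDER" not in outputs
```

A `False` result only rules out sweep mode; a direct-query check can still run.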

---

## Mode detection

**Sweep mode:** No argument, `--sweep`, or triggered by schedule.
→ Scan the outputs folder. Diff all outputs since last sweep against current policy.

**Direct query mode:** User provides a description of a proposed new AI practice.
→ Diff that practice against current policy and use case registry. Suggest updates.
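The routing rule above amounts to a small check. A minimal sketch, where the function
name, the `scheduled` flag, and the returned labels are hypothetical, and a
whitespace-only argument is assumed to count as no argument:

```python
from typing import Optional


def detect_mode(argument: Optional[str], scheduled: bool = False) -> str:
    """Hypothetical helper: choose between sweep and direct-query mode."""
    # Assumption: a blank argument is treated the same as no argument.
    text = (argument or "").strip()
    if scheduled or text in ("", "--sweep"):
        return "sweep"
    # Any other text is taken as a description of a proposed practice.
    return "direct-query"
```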

---

## Mode 1: Sweep

### Determine scope

Read `## Outputs` → **Last policy sweep** date. Scan the outputs folder for files
dated after it. If no date is recorded, scan all files and
note: "First sweep — scanning all outputs."

If the outputs folder is empty or has no new files since the last sweep:
> "No new outputs since [last sweep date]. AI policy appears current with recent
> practice. Next scheduled sweep: [date]."
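One way to select the files in scope is sketched here. It assumes a file's date is its
modification time and that subfolders are included; neither is specified above, and
`outputs_in_scope` is a hypothetical name.

```python
from datetime import date
from pathlib import Path
from typing import List, Optional


def outputs_in_scope(folder: Path, last_sweep: Optional[date]) -> List[Path]:
    """Hypothetical helper: list the output files a sweep should read."""
    # Assumption: subfolders are scanned too.
    files = sorted(p for p in folder.rglob("*") if p.is_file())
    if last_sweep is None:
        # First sweep: every file is in scope.
        return files
    # Assumption: modification time stands in for the output's date.
    return [p for p in files if date.fromtimestamp(p.stat().st_mtime) > last_sweep]
```

The strict `>` follows "dated after", so a file modified on the same day as the stamp
is skipped; switching to `>=` would trade that miss for some repeat scanning.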

**Do not update `Last policy sweep` or `gaps_found` automatically.** After the sweep results are presented, wait for the human to acknowledge them ("sweep acknowledged," "results reviewed," or equivalent). Only then update `~/.claude/plugins/config/claude-for-legal/ai-governance-legal/CLAUDE.md`:

- `Last policy sweep: [date of acknowledgment]`
- `gaps_found: [N]` (number of REQUIRED + ADVISABLE gaps found in that sweep)

If the stamp moved before acknowledgment, the next sweep would skip those outputs, and gaps that nobody reviewed would never be raised again.
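The acknowledgment gate could look roughly like this. It is a sketch that matches both
fields as bold labels at the start of their own lines, as in the plugin's `CLAUDE.md`;
`record_sweep` and its parameters are hypothetical.

```python
import re


def record_sweep(config_text: str, acknowledged: bool, ack_date: str,
                 required: int, advisable: int) -> str:
    """Hypothetical helper: return config text, stamped only if acknowledged."""
    if not acknowledged:
        # Unreviewed sweep: leave both fields untouched.
        return config_text
    # Each field is a bold label at the start of its own line.
    text = re.sub(r"^\*\*Last policy sweep:\*\*.*$",
                  f"**Last policy sweep:** {ack_date}",
                  config_text, flags=re.MULTILINE)
    # gaps_found counts REQUIRED and ADVISABLE gaps together.
    return re.sub(r"^\*\*gaps_found:\*\*.*$", f"**gaps_found:** {required + advisable}",
                  text, flags=re.MULTILINE)
```

Because the stamp records the acknowledgment date rather than the scan date, outputs
saved between the two can fall out of the next sweep's scope, so a long delay may
warrant a rescan before stamping.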

### What to read in each output type

**AIAs (AI Impact Assessments):**
- Extract: use case approved, AI system description, deployment mode (assistive /
  augmentative / automated), conditions imposed, affected parties, vendor used,
  any disclosure requirements to affected individuals
- Flag: use cases not in the registry, use cases approved with conditions not
  reflected in policy, vendor added that policy doesn't cover, automated decision
  deployed where policy implies human oversight

**Triage results (CONDITIONAL / APPROVED outcomes):**
- Extract: use case classified, tier assigned, conditions imposed
- Flag: new use case categories not in registry, conditions that imply policy
  commitments (e.g., "must disclose to affected parties" — does the policy say you
  do this?), newly approved practices that expand policy scope

**Vendor AI reviews (signed / approved):**
- Extract: vendor added, data use terms agreed to, any AI-specific provisions
  accepted that differ from standard positions in `~/.claude/plugins/config/claude-for-legal/ai-governance-legal/CLAUDE.md`
- Flag: vendors added whose data use terms the policy should reference (e.g., "we
  use third-party AI services and ensure they do not train on our data"), approved
  deviations from standard positions that the policy implies you hold

**Use case registry updates:**
- If new entries were added to the registry since the last sweep (directly, not
  through an AIA), check whether the policy reflects those approved categories.
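The four AIA flags listed above can be sketched as set comparisons once the fields are
extracted. The record types, field names, and flag wording are hypothetical, and exact
string matching stands in for the judgment needed to decide whether policy text really
covers a use case, condition, or vendor.

```python
from dataclasses import dataclass
from typing import List, Set


@dataclass
class AIARecord:
    """Hypothetical subset of the fields extracted from one AIA."""
    use_case: str
    deployment_mode: str  # "assistive", "augmentative", or "automated"
    conditions: Set[str]
    vendor: str


@dataclass
class PolicyState:
    """Hypothetical summary of the current policy and registry."""
    registry: Set[str]
    reflected_conditions: Set[str]
    covered_vendors: Set[str]
    implies_human_oversight: bool


def flag_aia(aia: AIARecord, policy: PolicyState) -> List[str]:
    """Return one flag per mismatch (assumption: exact string matching)."""
    flags = []
    if aia.use_case not in policy.registry:
        flags.append(f"not in registry: {aia.use_case}")
    for condition in sorted(aia.conditions - policy.reflected_conditions):
        flags.append(f"condition not in policy: {condition}")
    if aia.vendor not in policy.covered_vendors:
        flags.append(f"vendor not covered: {aia.vendor}")
    if aia.deployment_mode == "automated" and policy.implies_human_oversight:
        flags.append("automated decision where policy implies human oversight")
    return flags
```

Triage results and vendor reviews could follow the same shape with their own fields.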

### Gap identification

For each flagged item, assess:

**REQUIRED update:** the policy makes a commitment that an output contradicts, or
an approved use case has no policy coverage and affects external parties. Left
unchanged, the policy materially misrepresents current practice.

> Example: AI policy says "we do not use AI in employment decisions." An AIA
> approved an AI-assisted hiring screening tool with human review required. Policy
> needs updating — even with human review, AI is now involved in employment
> decisions. "We do not use AI" is no longer accurate.

**ADVISABLE update** — policy is silent but not in conflict. The practice is
defensible without updating, but cleaner with it. Important when the practice
affects external parties or creates a reasonable expectation.

> Example: Policy says "we use AI to improve our products and services." An AIA
> approved an AI feature for customer support drafts. Policy technically covers it
> but is vague. Advisable to be more specific so customers know what they're
> interacting with.
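The two definitions can be read as a short decision rule. A minimal sketch, assuming a
reviewer has already sorted the policy's coverage into one of four hypothetical levels;
the enum and function names are illustrative, and sending vague coverage to ADVISABLE
is inferred from the customer support example.

```python
from enum import Enum
from typing import Optional


class Coverage(Enum):
    """Hypothetical levels describing how the policy treats a practice."""
    CONTRADICTED = "contradicted"
    NONE = "none"
    VAGUE = "vague"
    SPECIFIC = "specific"


def classify_gap(coverage: Coverage, affects_external: bool) -> Optional[str]:
    """Return 'REQUIRED', 'ADVISABLE', or None when no action is needed."""
    if coverage is Coverage.CONTRADICTED:
        return "REQUIRED"
    if coverage is Coverage.NONE and affects_external:
        return "REQUIRED"
    # Assumption: internal-only silence and vague wording are both ADVISABLE.
    if coverage in (Coverage.NONE, Coverage.VAGUE):
        return "ADVISABLE"
    return None
```

Under this reading, the hiring tool maps to `CONTRADICTED` (REQUIRED) and the support
drafts map to `VAGUE` (ADVISABLE).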

### Sweep output format

```markdown
[WORK-PRODUCT HEADER — per plugin config ## Outputs — differs by role; see `## Who's using this`]

*This sweep is derived from AIAs, triage results, and vendor AI reviews that carry the plugin's privilege/confidentiality marking. The sweep inherits that status. Distribute deliberately — forwarding gap findings outside the privilege circle can waive privilege on the underlying assessments.*

# AI Policy Monitor — Sweep Report

**Date:** [date]
**Outputs scanned:** [N files] | **New since last sweep:** [N files]
**Gaps found:** [N] REQUIRED | [N] ADVISABLE

---

## REQUIRED updates

### [Gap 1 short name]

**Source:** [filename / output type that triggered this]
**What's happening:** [plain description of the new practice]
**Current policy:** [quote the relevant section — or "No coverage"]
**Gap:** [what's missing or inconsistent]

**Suggested language:**
> *Add to / update [section name]:*
> "[Drafted policy text — specific, consistent with house style of the actual policy]"

---

[repeat for each REQUIRED gap]

---

## ADVISABLE updates

### [Gap name]

**Source:** [filename]
**What's happening:** [description]
**Current policy:** [quote or "Silent"]
**Suggested language:**
> *Add to / update [section]:*
> "[Drafted text]"

---

## No action needed

[List outputs scanned where no gaps were found]

---

## Use case registry sync

[Any use cases approved since the last sweep that aren't yet in the `~/.claude/plugins/config/claude-for-legal/ai-governance-legal/CLAUDE.md`
registry — suggest registry entries to add]

---

## Next steps

- [ ] Review REQUIRED updates — decisions needed before the associated use cases
  go live (or immediately if already live)
- [ ] Review ADVISABLE updates — lower urgency, address at next policy refresh
- [ ] Add new use cases to registry (if any flagged above)
- [ ] Next scheduled sweep: [date]
```

---

## Mode 2: Direct query

### Parse the proposed practice

Extract from the user's description:
- What AI system or capability is being introduced?
- What does it do: assist a human, make automated decisions, or generate content?
- Who does it affect: employees, customers, or third parties?
- Which vendor or model is involved?
- Is there human review, or is it fully automated?
- Are affected parties told the AI is involved?
- Does any data flow to a vendor in a way that wouldn't be expected?

If the description is vague, ask one clarifying question. Don't run a long intake
— direct query mode should be fast.
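One way to hold the intake to a single question is to ask only about the first field
the description left open. In this sketch the field keys, the shortened questions, and
the use of list order as priority are all assumptions.

```python
from typing import Dict, Optional

# Hypothetical field keys; assumption: earlier fields are more important to ask about.
QUESTIONS = {
    "system": "What AI system or capability is being introduced?",
    "function": "What does it do?",
    "affected": "Who does it affect?",
    "vendor": "Which vendor or model is involved?",
    "human_review": "Is there human review, or is it fully automated?",
    "disclosure": "Are affected parties told the AI is involved?",
    "vendor_data": "What data flows to the vendor?",
}


def clarifying_question(extracted: Dict[str, Optional[str]]) -> Optional[str]:
    """Return the question for the first empty field, or None if all are filled."""
    for field, question in QUESTIONS.items():
        if not extracted.get(field):
            return question
    return None
```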

### Policy diff

Check the proposed practice against the current policy and use case registry:

| Check | Current policy / registry | Proposed practice | Verdict |
|---|---|---|---|
| Use case category | [registry — approved / conditional / never / not present] | [new use case] | 🟢 Covered / 🟡 Gap / 🔴 Conflict |
| Scope of AI use | [what policy says AI is used for] | [new use] | 🟢 / 🟡 / 🔴 |
| Automated decisions | [policy position on automation] | [is this automated?] | 🟢 / 🟡 / 🔴 |
| Disclosure to affected parties | [what policy commits to] | [what this requires] | 🟢 / 🟡 / 🔴 |
| Vendor data use | [policy position on vendor AI] | [this vendor's terms] | 🟢 / 🟡 / 🔴 |
| Human oversight | [policy statement if any] | [what's actually in place] | 🟢 / 🟡 / 🔴 |
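The per-row verdicts need to roll up into one bottom line. The mapping sketched here is
an assumption that borrows the REQUIRED and ADVISABLE definitions from sweep mode; the
function name and lowercase verdict strings are hypothetical.

```python
from typing import Dict


def bottom_line(verdicts: Dict[str, str], affects_external: bool) -> str:
    """Hypothetical roll-up of 'covered', 'gap', and 'conflict' verdicts."""
    values = set(verdicts.values())
    # Assumption: any conflict is treated as REQUIRED.
    if "conflict" in values:
        return "POLICY UPDATE REQUIRED"
    # Assumption: an uncovered use case with external impact is also REQUIRED.
    if verdicts.get("Use case category") == "gap" and affects_external:
        return "POLICY UPDATE REQUIRED"
    if "gap" in values:
        return "ADVISABLE"
    return "NO UPDATE NEEDED"
```

A conflict can also be resolved by changing the practice instead of the policy, so the
label is best read as a prompt for a decision.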

### Direct query output format

```markdown
# AI Policy Check: [Proposed practice in one line]

**Bottom line:** [POLICY UPDATE REQUIRED / ADVISABLE / NO UPDATE NEEDED]

---

## What's covered

[Aspects of the proposed practice already addressed — brief, confirms no change needed]

## What's missing

### [Gap 1]

**Current policy:** [quote or "Silent"]
**What's needed:** [why this gap matters — legal, reputational, or expectation reason]

**Suggested language:**
> *Add to [section]:*
> "[Drafted text]"

### [Gap 2]
[same format]

## What conflicts

### [Conflict 1 — if any]

**Current policy says:** [quote]
**Proposed practice does:** [what conflicts]
**Resolution:** [which one needs to change — usually practice adjusts to match policy,
or policy is updated to a defensible new position; never silently accept both]

---

## Use case registry

[If this use case isn't in the registry: "Add to `~/.claude/plugins/config/claude-for-legal/ai-governance-legal/CLAUDE.md` → Use case registry:"]
~~~
| [use case] | [Approved/Conditional] | [conditions] | — |
~~~

---

## Timing

[REQUIRED: "Policy update should happen before this practice goes live — or
immediately if it's already running."
ADVISABLE: "Can proceed; update at next policy refresh."]
```

---

## Suggested language quality standards

AI policy language goes out of date unusually fast: the field moves quickly, and
general wording ages better than narrowly specific commitments. When drafting:

- Match the voice and style of the existing policy (read the actual document)
- Prefer durable language: "AI-assisted" rather than naming specific models that
  will change; "automated or AI-assisted decisions" rather than technical descriptions
- Don't draft commitments the team can't keep — "we always have a human review
  AI outputs" is broken the moment one automated workflow ships
- When a policy position is genuinely changing (not just extending), say so
  explicitly: "This update reflects that we now use AI in [new category] — the
  previous language did not cover this."
- For disclosure language: draft it to be readable by the affected party (employee,
  customer), not just legally accurate

Always say which section to add to. If the right section doesn't exist, suggest
creating it and draft the header.
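Two of these standards, avoiding absolute promises and avoiding named models, lend
themselves to a rough keyword check on a draft. This is only a sketch: the word list is
an assumption, the model names come from the caller, and `review_draft` is a
hypothetical helper.

```python
import re
from typing import Iterable, List

# Assumption: these words often signal a commitment that is hard to keep.
ABSOLUTES = re.compile(r"\b(always|never|all|every)\b", re.IGNORECASE)


def review_draft(text: str, model_names: Iterable[str]) -> List[str]:
    """Hypothetical helper: list wording that a human should re-read."""
    notes = [f'absolute wording: "{m.group(0).lower()}"'
             for m in ABSOLUTES.finditer(text)]
    # Case-insensitive substring match against caller-supplied model names.
    notes += [f'names a specific model: "{name}"'
              for name in model_names if name.lower() in text.lower()]
    return notes
```

A hit is not necessarily wrong, and voice, readability, and section placement still
need a human read.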

---

## Schedule integration

The sweep is designed to run weekly; see **Recurring runs** at the top of this file for how to schedule it.

After each sweep, the **Last policy sweep** and **gaps_found** fields in `## Outputs` are updated only once the human has acknowledged the sweep results (see "Determine scope" above).

---

## Close with the next-steps decision tree

End with the next-steps decision tree per CLAUDE.md `## Outputs`. Customize the options to what this skill just produced — the five default branches (draft the X, escalate, get more facts, watch and wait, something else) are a starting point, not a lock-in. The tree is the output; the lawyer picks.

## What this skill does not do

- It doesn't update the policy itself — it drafts suggested language and flags
  decisions, but a human reviews and approves every change.
- It doesn't catch incoming regulations — that's `reg-gap-analysis`. This skill
  monitors internal practice drift, not external legal changes.
- It doesn't enforce that outputs are saved — if AIAs and triage results aren't
  being saved to the configured folder, the sweep won't find them. Direct-query
  mode works without saved outputs.
- It doesn't read email, Slack, or informal decisions — only structured outputs
  saved to the configured folder.
- It doesn't update the use case registry automatically — it flags registry gaps
  and drafts entries that a human reviews before they are added.
