---
name: policy-starter
description: >
  Draft a firm AI usage policy from published model policies, adapted to your
  practice profile — a research-and-synthesis tool whose output is a draft for
  attorney review and adoption, not a finished policy. Use when user says "draft
  an AI policy", "we need an AI policy", "build an AI usage policy", "our firm
  needs a GenAI policy", or similar requests to generate a first-cut internal
  AI policy.
argument-hint: "[optional — scope hint, e.g. 'firm-wide', 'legal team only', 'update existing']"
---

# /policy-starter

1. Read `~/.claude/plugins/config/claude-for-legal/ai-governance-legal/CLAUDE.md`. If the practice profile is unpopulated, stop and direct to `/ai-governance-legal:cold-start-interview`.
2. Use the framework below.
3. Run the scope interview — which sections does the policy need to cover, who's the audience, what's the deployment context. Do not skip to drafting.
4. Web search for the current published model policies and guidance relevant to the deployment context (ABA, state bars, ILTA, CLOC, NIST, peer-firm / peer-company policies, current state AI laws, EU AI Act, sector regulators as applicable).
5. Draft the selected sections, sourced from the model policies, with `[review]` flags on every choice point and `[review]` open questions at the bottom of each section.
6. Output with the draft header ("DRAFT FOR INTERNAL LEGAL REVIEW — NOT FOR DISTRIBUTION"), the sources block, the reviewer note, and the adoption checklist.
7. Close with the next-steps decision tree.

```
/ai-governance-legal:policy-starter
/ai-governance-legal:policy-starter "we need an AI policy for our 30-lawyer firm"
/ai-governance-legal:policy-starter "update our existing policy for the 2026 state AI laws"
```

---

## Matter context

Check `## Matter workspaces` in the practice-level CLAUDE.md. If `Enabled` is `✗` (the default for in-house users), skip the rest of this section: skills use practice-level context and the matter machinery is invisible. If it is enabled:

- If there is no active matter, ask: "Which matter is this for? Run `/ai-governance-legal:matter-workspace switch <slug>` or say `practice-level`."
- Load the active matter's `matter.md` for matter-specific context and overrides.
- Write outputs to the matter folder at `~/.claude/plugins/config/claude-for-legal/ai-governance-legal/matters/<matter-slug>/`.
- Never read another matter's files unless `Cross-matter context` is `on`.
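
The matter-context branching can be sketched as a small decision function. This is a minimal sketch, not how the plugin is implemented: the function names and the returned labels are hypothetical, and it assumes the `Enabled` and `Cross-matter context` settings have already been parsed into booleans. Only the base path comes from this skill.

```python
from pathlib import Path
from typing import Optional, Tuple

# Path from the skill text; left unexpanded so the sketch touches no files.
BASE = Path("~/.claude/plugins/config/claude-for-legal/ai-governance-legal")


def resolve_matter(enabled: bool, active: Optional[str]) -> Tuple[str, Optional[Path]]:
    """Hypothetical helper: return (context label, matter output folder)."""
    if not enabled or active == "practice-level":
        return "practice-level", None  # no matter folder is involved
    if active is None:
        return "ask-user", None  # workspaces on, but no matter chosen yet
    return "matter", BASE / "matters" / active


def may_read(active: str, target: str, cross_matter_on: bool) -> bool:
    """Hypothetical helper: another matter is readable only with cross-matter on."""
    return target == active or cross_matter_on


# "acme-dispute" is an invented slug for illustration.
label, folder = resolve_matter(True, "acme-dispute")
print(label, folder)
```

Returning `ask-user` instead of falling back to a default means the skill stops and asks before it writes anything into a matter folder.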

---

## Purpose

Many firms and in-house teams don't have a written AI usage policy yet, or are
running on a 2024-vintage one that doesn't mention the state AI laws, the EU
AI Act implementing acts, the 2025 COPPA amendments, or how the team actually
ended up using Copilot and Claude for Work. This skill produces a **draft**
policy to bring to the decision-maker (GC, managing partner, executive
committee, board, head of IT, head of HR), not a finished policy to circulate.

The discipline of this skill:

1. **Source from published model policies, not from invention.** Search for and
   read the ABA AI Toolkit, state bar guidance, ILTA's model policy, CLOC's
   templates, and peer-firm / peer-company policies that are public. Cite what
   each source says and adapt it — don't generate policy language out of thin
   air.
2. **Settle the scope before drafting.** A policy that tries to cover
   everything covers nothing. Ask the user which sections the policy needs and
   let them pick. Then build each picked section with `[review]` flags on every
   choice point.
3. **Flag every judgment call.** The output is a draft the attorney reviews and
   adopts; every threshold, every named tool, every disclosure trigger, every
   enforcement consequence is a `[review]` line.
4. **Match the header to the audience.** This output may be read beyond legal
   (by HR, IT, or all staff), so adapt the header accordingly.

This skill does NOT finalize, distribute, publish, or even recommend a specific
position on the hard calls. It produces a draft and surfaces the choices.

## Read `~/.claude/plugins/config/claude-for-legal/ai-governance-legal/CLAUDE.md` first

Before drafting, always read the practice profile. The sections that drive the
draft:

- `## Company profile` — AI role (Builder / Deployer / Both), regulatory footprint,
  external commitments, practice setting
- `## Use case registry` — what's already approved, conditional, or a red line
- `## AI policy commitments` — what a prior or current policy already says
- `## Vendor AI governance` — what the team already requires from vendors
- `## Governance team and escalation` — who approves, who escalates
- `## Who's using this` — Role (lawyer / non-lawyer) governs the header and the
  "adopt this" framing

If `## AI policy commitments` is populated, this is an UPDATE, not a new draft —
treat the existing policy as the base and propose changes. If it's empty, this
is a first-cut draft.
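
The update-or-new check can be sketched by splitting the profile on its `## ` headings. A minimal sketch, assuming the profile is plain Markdown and that a leftover `[PLACEHOLDER]` token counts as empty; `read_sections`, `draft_mode`, and the sample profile text are hypothetical.

```python
import re
from typing import Dict


def read_sections(markdown: str) -> Dict[str, str]:
    """Hypothetical helper: map each level-2 heading to its stripped body text."""
    sections, current = {}, None
    for line in markdown.splitlines():
        match = re.match(r"^## (.+?)\s*$", line)  # "### x" does not match
        if match:
            current = match.group(1)
            sections[current] = []
        elif current is not None:
            sections[current].append(line)
    return {name: "\n".join(body).strip() for name, body in sections.items()}


def draft_mode(sections: Dict[str, str]) -> str:
    """Return "update" if commitments exist, otherwise "first-cut"."""
    body = sections.get("AI policy commitments", "")
    # Assumption: an unfilled [PLACEHOLDER] token means the section is empty.
    populated = bool(body.replace("[PLACEHOLDER]", "").strip())
    return "update" if populated else "first-cut"


# Invented sample profile with an unfilled commitments section.
profile = "## Company profile\nDeployer\n\n## AI policy commitments\n[PLACEHOLDER]\n"
print(draft_mode(read_sections(profile)))  # prints "first-cut"
```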

## Scope interview (do this BEFORE drafting)

Ask the user which sections the policy should cover. Present as a checklist —
the user picks, you build. Do not pre-decide.

> **What should the AI policy cover? Pick the sections you want in the draft:**
> 1. **Scope** — who the policy applies to (all staff, certain roles, contractors), what tools it covers (GenAI only, all AI, specific vendors), what data is in/out of scope.
> 2. **Permitted and prohibited uses** — the approved categories, the red lines, the "ask first" cases.
> 3. **Approval and review** — who approves a new tool, who approves a new use case, how the review request is filed, what the SLA is.
> 4. **Disclosure** — to clients (for firms), to courts, to counterparties, to employees, to end users of an AI feature.
> 5. **Data handling** — what confidential/client/privileged data can go where, data residency, vendor retention terms, training-on-data posture.
> 6. **Training and certification** — who has to take training, on what cadence, consequences for non-completion.
> 7. **Incidents and reporting** — what counts as an AI incident, how to report, who handles.
> 8. **Enforcement** — what happens when the policy is violated, link to disciplinary framework.
> 9. **Review cadence and ownership** — how often the policy gets updated, who owns updates, how changes are communicated.
> 10. **Glossary** — defined terms (GenAI, approved tool, high-risk use, consequential decision, confidential data, etc.).
>
> Default starter pack for a firm / in-house legal team that's never had a policy: 1, 2, 3, 4, 5, 9. Skip the rest for v1.

After the user picks, ask for the two remaining inputs:

> **Two more inputs before I draft:**
> - **Audience** — who's reading this? (All staff / legal team only / attorneys plus staff / client-facing version also needed) This drives tone and the glossary.
> - **Deployment context** — (a) law firm, (b) in-house legal at a company (policy covers legal or company-wide?), (c) legal aid / clinic, (d) government. This drives which model policies I search.
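
Turning the user's checklist reply into a section list can be sketched as follows. The section names and the starter pack come from the checklist; `picked_sections` and the reply phrase "starter pack" are assumptions made for illustration.

```python
import re
from typing import List

SECTIONS = {
    1: "Scope", 2: "Permitted and prohibited uses", 3: "Approval and review",
    4: "Disclosure", 5: "Data handling", 6: "Training and certification",
    7: "Incidents and reporting", 8: "Enforcement",
    9: "Review cadence and ownership", 10: "Glossary",
}
STARTER_PACK = [1, 2, 3, 4, 5, 9]


def picked_sections(reply: str) -> List[str]:
    """Hypothetical helper: sections the user chose, in checklist order."""
    if reply.strip().lower() == "starter pack":  # assumed shorthand reply
        numbers = STARTER_PACK
    else:
        numbers = sorted({int(n) for n in re.findall(r"\d+", reply)})
    unknown = [n for n in numbers if n not in SECTIONS]
    if unknown:
        raise ValueError(f"not on the checklist: {unknown}")
    return [SECTIONS[n] for n in numbers]


print(picked_sections("9, 1, 4"))
```

A reply with no numbers, such as "just draft a full policy", yields an empty list. That is the cue to show the checklist again, not to default to all ten sections.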

## Source the model policies

Before drafting, run web searches for the most recent published model AI
policies and guidance.

**Derive the model policy sources from the practice profile's `## Regulatory footprint`.** Don't hardcode US sources for a global user.

| Jurisdiction | Model policy sources |
|---|---|
| US | ABA Formal Opinion 512, state bar guidance (CA, FL, NY, TX all have published AI guidance), ILTA model policy, CLOC templates, peer firm published AI policies |
| UK | Solicitors Regulation Authority risk outlook, Law Society AI principles, ICO AI guidance, Bar Council guidance |
| EU | EU AI Act compliance framework (Article 4 AI literacy, Article 17 quality management), national DPA AI guidance (CNIL, DSB, Garante, AEPD), EDPB guidelines, EU institutions' AI policies |
| Australia | Law Council of Australia AI guidelines, OAIC AI guidance, state law society guidance, Australian AI Ethics Framework |
| Singapore | PDPC Model AI Governance Framework, MinLaw guidance, MAS AI fairness principles (for financial services) |
| Canada | Law Society of Ontario/BC/Alberta AI guidance, OPC AI guidance, TBS Directive on Automated Decision-Making |
| Multi-jurisdiction | Use all applicable sources, and note where they diverge (e.g., the EU requires human oversight documentation that the US doesn't; Australia focuses on voluntary ethics frameworks; Singapore focuses on sectoral regulation) |

If the practice profile's footprint is empty or `[PLACEHOLDER]`, ask: "What jurisdiction(s) does your organization operate in? I'll draft from the model policies that match your regulatory environment and professional responsibility framework, not a US-centric template."
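
The lookup from footprint to search targets might look like this. A minimal sketch: the mapping is an abbreviated subset of the table's rows, and `plan_searches`, its result keys, and the handling of jurisdictions missing from the mapping are assumptions.

```python
from typing import List

# Abbreviated from the jurisdiction table; not the full source lists.
MODEL_SOURCES = {
    "US": ["ABA Formal Opinion 512", "ILTA model policy", "CLOC templates"],
    "UK": ["ICO AI guidance", "Bar Council guidance"],
    "EU": ["EU AI Act Article 4", "EU AI Act Article 17", "EDPB guidelines"],
}


def plan_searches(footprint: List[str]) -> dict:
    """Hypothetical helper: decide what to search for, or whether to ask first."""
    named = [j.strip() for j in footprint if j.strip() not in ("", "[PLACEHOLDER]")]
    return {
        "ask_user": not named,  # empty footprint: ask, never default to US
        "sources": {j: MODEL_SOURCES[j] for j in named if j in MODEL_SOURCES},
        # Assumption: jurisdictions with no mapping are surfaced, not dropped.
        "unmapped": [j for j in named if j not in MODEL_SOURCES],
        "note_divergence": len(named) > 1,  # the multi-jurisdiction row applies
    }


plan = plan_searches(["US", "EU"])
print(plan["sources"])
```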

For each source the draft uses, **record it in a "Sources" block at the top of
the output** with: name, URL, date accessed, and what the draft took from it.

If a web search can't be run, note in the reviewer note: "Could not run web
search — draft sourced from training knowledge alone, verify against current
versions of the cited sources before adopting." The verification log applies.

## The draft

Output follows a consistent structure. **Every choice point gets a `[review]`
flag.** The user has to decide; the skill presents options.

### Header

```
DRAFT FOR INTERNAL LEGAL REVIEW — NOT FOR DISTRIBUTION
Prepared for: [firm / company name from practice profile]
Date: [today's date]
Prepared by: ai-governance-legal policy-starter skill, adapted from published model policies
Not for adoption, distribution, posting, or reliance until reviewed, adapted, and approved by [attorney / GC / managing partner / executive committee per the governance team section of the practice profile].
```

When the Role in `## Who's using this` is Non-lawyer, add one more line under
the header: "If you are not a licensed attorney, solicitor, barrister, or other
authorised legal professional in your jurisdiction, bring this draft to your
attorney contact ([name from practice profile]) before using any of it. This is
a starting draft for their review, not a policy you can adopt."
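
Filling the header template, including the non-lawyer branch, can be sketched as below. The wording is copied from this section; `render_header`, its parameters, the ISO date format, and the sample values are assumptions.

```python
from datetime import date
from typing import Optional


def render_header(org: str, today: date, approver: str, role: str,
                  attorney_contact: Optional[str] = None) -> str:
    """Hypothetical helper: fill the draft header from practice-profile values."""
    lines = [
        "DRAFT FOR INTERNAL LEGAL REVIEW \u2014 NOT FOR DISTRIBUTION",
        f"Prepared for: {org}",
        f"Date: {today.isoformat()}",  # assumed format: YYYY-MM-DD
        "Prepared by: ai-governance-legal policy-starter skill, "
        "adapted from published model policies",
        "Not for adoption, distribution, posting, or reliance until reviewed, "
        f"adapted, and approved by {approver}.",
    ]
    if role.strip().lower() == "non-lawyer":
        if not attorney_contact:
            # Assumption: stop and ask rather than invent a name.
            raise ValueError("non-lawyer role needs an attorney contact")
        lines.append(
            "If you are not a licensed attorney, solicitor, barrister, or other "
            "authorised legal professional in your jurisdiction, bring this draft "
            f"to your attorney contact ({attorney_contact}) before using any of it. "
            "This is a starting draft for their review, not a policy you can adopt."
        )
    return "\n".join(lines)


# Invented sample values.
header = render_header("Example LLP", date(2026, 1, 15), "the GC", "Non-lawyer", "A. Counsel")
print(header)
```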

### Sources block (at the top, under the header)

A table of the model policies / guidance / regulations the draft drew from:

| Source | URL | Accessed | What the draft took from it |
|---|---|---|---|
| ABA Formal Op. 512 | [url] | [date] | Disclosure and competence framing |
| ILTA Model AI Policy v.[X] | [url] | [date] | Approval workflow, data handling |
| [State] Bar Op. [X] | [url] | [date] | Disclosure to clients |
| [peer firm] published AI policy | [url] | [date] | Scope language |
| Colorado SB 24-205 | [url] | [date] | High-risk AI definition |
| EU AI Act, Art. [X] | [url] | [date] | Vendor flow-down |
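
One way to build this table so that no row ships with a blank cell is sketched here. The four columns match the table; `render_sources` and the choice to reject incomplete rows are assumptions, and the sample row keeps the `[url]` and `[date]` placeholders unfilled.

```python
from typing import List, Tuple

COLUMNS = ("Source", "URL", "Accessed", "What the draft took from it")


def render_sources(rows: List[Tuple[str, str, str, str]]) -> str:
    """Hypothetical helper: render the Sources block as a Markdown table."""
    lines = ["| " + " | ".join(COLUMNS) + " |", "|" + "---|" * len(COLUMNS)]
    for row in rows:
        # Assumption: a row missing any field is an error, not a blank cell.
        if len(row) != len(COLUMNS) or not all(cell.strip() for cell in row):
            raise ValueError(f"incomplete source record: {row!r}")
        # Escape literal pipes so a cell cannot split into extra columns.
        cells = (cell.replace("|", "\\|") for cell in row)
        lines.append("| " + " | ".join(cells) + " |")
    return "\n".join(lines)


table = render_sources([
    ("ABA Formal Op. 512", "[url]", "[date]", "Disclosure and competence framing"),
])
print(table)
```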

### Executive summary

Three paragraphs max. What the policy does, who it binds, what the reader has
to do before it takes effect.

### The sections

Include only the sections the user picked, in the order of the scope-interview checklist. For each:

- A **header and scope** sentence.
- The **substantive rules**, adapted from the cited model policies. Every
  specific threshold, number, named tool, named vendor, or escalation contact
  is `[review]`. Example: "Confidential client data may not be entered into
  [general-purpose consumer AI tools] `[review — list tools, or reference the
  approved-tools list]`. Use of such data in [approved firm-licensed tools]
  `[review — list tools]` is permitted subject to the data handling section."
- **Source attribution** inline where a rule is adapted from a specific source.
  Example: "Attorneys must verify the accuracy of all AI-generated work product
  before using it in representation of a client `[ABA Formal Op. 512]`."
- **Open questions** at the bottom of each section: 2-3 decisions the attorney
  needs to make before the section is ready. These are the "we don't have a
  position here yet" items, distinct from the inline `[review]` flags, which
  are the "fill in the specifics" items.
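
The per-section shape described in this list can be sketched as a small data structure. `PolicySection`, its Markdown layout, and the sample title, scope sentence, and contractor question are hypothetical; the sample rule and the paralegal question are taken from this skill.

```python
from dataclasses import dataclass
from typing import List


@dataclass
class PolicySection:
    """Hypothetical container for one drafted section."""
    title: str
    scope: str
    rules: List[str]           # each carries its inline citation or flag
    open_questions: List[str]  # positions not yet taken

    def render(self) -> str:
        if not 2 <= len(self.open_questions) <= 3:
            raise ValueError("each section needs 2-3 open questions")
        lines = [f"## {self.title}", "", self.scope, ""]
        lines += [f"- {rule}" for rule in self.rules]
        lines += ["", "**Open questions**", ""]
        lines += [f"{i}. {q}" for i, q in enumerate(self.open_questions, start=1)]
        return "\n".join(lines)


section = PolicySection(
    title="Permitted and prohibited uses",
    scope="Covers use of AI tools in client work.",  # invented sample sentence
    rules=["Attorneys must verify the accuracy of all AI-generated work product "
           "before using it in representation of a client `[ABA Formal Op. 512]`."],
    open_questions=["Should paralegals be permitted to use AI for first-draft work?",
                    "Do contractors fall under this section?"],  # second is invented
)
print(section.render())
```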

### Adoption checklist

At the end of the draft, a checklist of the things that have to happen before
the policy is adopted. Don't invent these — pull from the practice profile's
governance team and escalation section. Typical items:

- [ ] Review by GC / managing partner `[review — name]`
- [ ] Review by IT / security `[review — name]`
- [ ] Review by HR (for enforcement / training sections) `[review — name]`
- [ ] Board / executive committee approval (if required) `[review — confirm whether required]`
- [ ] Training materials drafted
- [ ] Announcement drafted
- [ ] Effective date set `[review]`
- [ ] Review cadence calendared `[review — annual is typical]`
- [ ] Add policy to the `## AI policy commitments` section of the practice
      profile once adopted

### Reviewer note

Place the standard reviewer note above the header, per the `## Outputs` section
of the practice profile. Use the block format:

> **⚠️ Reviewer note**
> - **Sources:** web search ✓ / not connected — cites from training knowledge
> - **Read:** practice profile · [N] published model policies
> - **Flagged for your judgment:** [N] `[review]` items inline · [N] open questions per section
> - **Currency:** searched for developments since [date]
> - **Before relying:** this is a DRAFT — bring to [approver from practice profile], don't distribute until adopted
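
The counts in the "Flagged for your judgment" line can be computed from the draft instead of estimated. A minimal sketch: the regular expression, the helper names, the sample text, and showing a range when sections differ are all assumptions.

```python
import re
from typing import List

# Matches a bare [review] and annotated flags, including ones that wrap lines.
REVIEW_FLAG = re.compile(r"\[review\b[^\]]*\]")


def count_review_flags(draft_body: str) -> int:
    """Hypothetical helper: number of inline review flags in the draft body."""
    return len(REVIEW_FLAG.findall(draft_body))


def flagged_line(draft_body: str, questions_per_section: List[int]) -> str:
    """Hypothetical helper; expects at least one drafted section."""
    low, high = min(questions_per_section), max(questions_per_section)
    # Assumption: show a range when sections have different counts.
    questions = str(low) if low == high else f"{low}-{high}"
    return (f"> - **Flagged for your judgment:** {count_review_flags(draft_body)} "
            f"`[review]` items inline \u00b7 {questions} open questions per section")


# Invented sample body with two flags, one of them wrapped across lines.
body = "Effective date set `[review]`. Approved tools `[review \u2014 list\n  tools]`."
print(flagged_line(body, [2, 3]))
```

Count on the draft body before prepending the note, because the note itself contains a literal `[review]` that would inflate the total by one.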

## Don'ts

- **Don't invent policy language.** Every substantive rule in the draft must be
  traceable to a cited source or flagged `[review — adapted, no direct source]`.
- **Don't pick the hard calls for the attorney.** "Should paralegals be
  permitted to use AI for first-draft work?" is a `[review]`, not a recommended
  position.
- **Don't produce a finished-looking policy.** The header, the reviewer note,
  and the `[review]` flags throughout are the signal that this is a draft. Do
  not soften them.
- **Don't skip the scope interview.** If the user says "just draft a full
  policy," push back: "A policy that tries to cover everything covers nothing.
  Which sections do you want? Here's the checklist." One or two rounds of
  negotiation are fine. Drafting without scope is the failure mode.
- **Don't generate section content the user didn't ask for.** If they picked 1,
  2, 3, 4, 5, 9, do those. Don't add section 6 because "a real policy needs
  training."
- **Don't recommend a specific vendor, tool, or consequence.** Flag those
  `[review]` with context on what a typical decision would be, not what the
  user's should be.
- **Don't promise legal sufficiency.** The draft is a starting point for
  attorney review, not a tested policy.
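
Two of these rules (no invented language, no unrequested sections) lend themselves to a mechanical pre-flight check. A minimal sketch, assuming citations appear as bracketed tags whose text exactly matches a name in the Sources block; both helpers and the two unsourced sample rules are hypothetical.

```python
import re
from typing import Iterable, List, Set


def untraceable_rules(rules: Iterable[str], sources: Set[str]) -> List[str]:
    """Hypothetical check: rules with neither a citation nor the no-source flag."""
    missing = []
    for rule in rules:
        tags = re.findall(r"\[([^\]]+)\]", rule)  # text inside each [...]
        cited = any(tag in sources for tag in tags)  # assumed exact-name match
        flagged = any(tag.startswith("review") and "no direct source" in tag
                      for tag in tags)
        if not (cited or flagged):
            missing.append(rule)
    return missing


def unrequested_sections(drafted: Iterable[int], picked: Iterable[int]) -> List[int]:
    """Hypothetical check: section numbers drafted but never picked."""
    return sorted(set(drafted) - set(picked))


rules = [
    "Verify AI-generated work product `[ABA Formal Op. 512]`.",
    "Log each use `[review \u2014 adapted, no direct source]`.",  # invented rule
    "Retain prompts for a fixed period `[review]`.",  # invented rule, no source
]
print(untraceable_rules(rules, {"ABA Formal Op. 512"}))
```

A bare `[review]` marks a choice point but says nothing about provenance, so the third rule is still reported. The check finds missing tags only; whether a cited source really supports the rule remains the attorney's call.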

## Handoffs

After the draft is produced, close with the decision tree from the practice
profile. The most common next steps:

1. **Tune the draft** — the user walks through the `[review]` flags and resolves
   them with the attorney; the skill re-runs with the decisions baked in.
2. **Stakeholder summary** — produce a one-page version for the board or
   executive committee explaining what the policy does and doesn't do.
3. **Training materials:** once the policy is adopted, use `/ai-governance-legal:aia-generation` to produce per-use-case training notes.
4. **Vendor sweep:** once the policy is adopted, run `/ai-governance-legal:vendor-ai-review` against the vendors the policy references to check conformance.
5. **Gap check against new regulation** — pair with `/ai-governance-legal:reg-gap-analysis` to test the draft against a specific regulation or guidance before adoption.

## Output scope reminder

The document this skill produces may reach HR, IT, and the broader business, not
just legal. Keep the language plain enough for non-lawyers to follow. Legal
precision belongs in the `[review]` flags and the sources, not in jargon.
