---
name: reg-gap-analysis
description: >
  Diff a new AI regulation or guidance against your current governance posture
  and surface gaps, priorities, and a remediation plan with owners and deadlines.
  Use when an AI regulation moves (or you learn about one you missed), or when
  the user says "new reg just dropped", "does [regulation] affect us", "gap analysis
  for EU AI Act", "compliance check against [AI law or guidance]", or pastes
  regulatory text.
argument-hint: "[regulation name, or paste regulatory text, or attach a document]"
---

# /reg-gap-analysis

1. Read `~/.claude/plugins/config/claude-for-legal/ai-governance-legal/CLAUDE.md`. Confirm regulatory footprint and use case registry are populated.
2. Research the currently operative text first, then follow the five-step workflow below.
3. Scope: does this regulation apply? (Jurisdiction, threshold, builder/deployer, sector.) If not, say so in one line and stop.
4. Extract requirements. Diff against current state in `~/.claude/plugins/config/claude-for-legal/ai-governance-legal/CLAUDE.md`.
5. Prioritize gaps. Output: remediation plan with must-do / should-do / already compliant / accepted gaps.
6. Save the analysis as a dated markdown doc for the file.

```
/ai-governance-legal:reg-gap-analysis "EU AI Act high-risk provisions"
```

---

## Purpose

The EU AI Act goes live. Colorado passes an AI law. The CFPB issues model risk
guidance. The FTC publishes an AI enforcement policy. Something moves — and now
you need to know what, if anything, you have to change.

This skill diffs the new requirement against your current AI governance posture
and produces a gap list with a remediation plan. The posture comes from
`~/.claude/plugins/config/claude-for-legal/ai-governance-legal/CLAUDE.md`: use case
registry, vendor positions, impact assessment practices, and AI policy commitments.

The AI regulatory landscape is moving faster than any other area of law right now.
When a regulation is genuinely ambiguous, say so. Don't paper over uncertainty —
legal teams need to know when they're on solid ground versus when they're making a
judgment call.

## Load current state

Read `~/.claude/plugins/config/claude-for-legal/ai-governance-legal/CLAUDE.md`:
- `## Regulatory footprint` — what already applies
- `## Use case registry` — what AI you're actually running, and under what conditions
- `## AI policy commitments` — what you've publicly or contractually committed to
- `## Vendor AI governance` — what vendor positions are in place
- `## Impact assessment house style` — what assessment practices exist
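
A gap analysis against an empty registry reports nothing useful, so it helps to check these sections before diffing. The block is a minimal sketch, assuming the config is plain markdown with `## ` headings and that an empty section means "not populated". The function names and sample text are hypothetical, and placeholder text would still count as populated.

```python
import re

# Section headings this skill reads from the config file.
REQUIRED_SECTIONS = [
    "Regulatory footprint",
    "Use case registry",
    "AI policy commitments",
    "Vendor AI governance",
    "Impact assessment house style",
]


def split_sections(markdown: str) -> dict[str, str]:
    """Hypothetical helper: map each `## ` heading to the text beneath it."""
    # The capture group keeps headings in the result: [preamble, h1, body1, h2, ...].
    parts = re.split(r"^## +(.+?)[ \t]*$", markdown, flags=re.MULTILINE)
    return {head: body.strip() for head, body in zip(parts[1::2], parts[2::2])}


def unpopulated(markdown: str) -> list[str]:
    """Hypothetical helper: required sections that are missing or empty."""
    sections = split_sections(markdown)
    # Assumption: an empty body means the section has not been filled in.
    return [name for name in REQUIRED_SECTIONS if not sections.get(name)]


# Illustrative config text, not a real CLAUDE.md.
SAMPLE = (
    "## Regulatory footprint\n- Jurisdiction A\n\n"
    "## Use case registry\n\n"
    "## AI policy commitments\n- Human review of adverse decisions\n"
)

print(unpopulated(SAMPLE))
```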

If the regulation clearly doesn't apply (wrong jurisdiction, below threshold,
wrong sector, or the builder/deployer distinction takes you out of scope), say so
directly: "Doesn't apply. Here's why: [reason]. No action needed."

---

## Research first, then workflow

Before running the gap analysis, research the currently operative AI regulatory regimes for the jurisdictions in the user's footprint. For each regime identify:

- **Scope** — who's covered (provider/builder vs. deployer vs. distributor vs. user; sectoral carve-outs).
- **Applicability thresholds** — revenue, user count, headcount, compute, model category, affected-population size.
- **Risk-tier definitions** — how the regime distinguishes tiers (prohibited / high-risk / limited-risk / minimal), what's in each.
- **Substantive obligations** — transparency, documentation, human oversight, bias testing, registration, incident reporting, vendor flow-down.
- **Enforcement mechanism** — which regulator, what penalties, any private right of action.
- **Effective dates** — many AI laws phase in obligations over 2-4 years; note which obligations are live vs. upcoming.

Cite the regulatory text with pinpoint references. Flag provisions subject to ongoing interpretation, delegated acts, or pending rulemaking. The AI regulatory landscape changes quickly — verify currency before advising.

Build the gap analysis from the researched requirements, not from hardcoded reference tables.
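
One way to hold the research is a record per regime, with an effective date on each obligation so live and upcoming duties can be separated. The block is a sketch under stated assumptions: the field names are hypothetical, and the "Example AI Act", its citations, and its dates are fictional stand-ins for researched values.

```python
from dataclasses import dataclass
from datetime import date


@dataclass(frozen=True)
class Obligation:  # hypothetical record
    summary: str
    citation: str  # pinpoint reference taken from research
    effective: date


@dataclass(frozen=True)
class Regime:  # hypothetical record, mirroring the research checklist
    name: str
    covered_roles: tuple[str, ...]
    thresholds: str
    risk_tiers: tuple[str, ...]
    regulator: str
    private_right_of_action: bool
    obligations: tuple[Obligation, ...]


def split_by_status(
    regime: Regime, as_of: date
) -> tuple[list[Obligation], list[Obligation]]:
    """Return (live, upcoming); upcoming is ordered soonest first."""
    live = [o for o in regime.obligations if o.effective <= as_of]
    upcoming = [o for o in regime.obligations if o.effective > as_of]
    return live, sorted(upcoming, key=lambda o: o.effective)


# Fictional regime: every value here is invented for illustration.
example = Regime(
    name="Example AI Act",
    covered_roles=("builder", "deployer"),
    thresholds="50 or more employees",
    risk_tiers=("prohibited", "high-risk", "minimal"),
    regulator="Example Authority",
    private_right_of_action=False,
    obligations=(
        Obligation("Register high-risk systems", "s. 9", date(2031, 6, 1)),
        Obligation("Disclose AI interaction", "s. 4", date(2030, 1, 1)),
        Obligation("File impact assessment", "s. 7", date(2030, 7, 1)),
    ),
)

live, upcoming = split_by_status(example, as_of=date(2030, 3, 1))
print("live:", [o.summary for o in live])
print("upcoming:", [o.summary for o in upcoming])
```

Dating each obligation rather than the regime as a whole is what makes phase-in visible.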

## Workflow

### Step 1: Scope the regulation

Before diffing, answer:

- **Does it apply?** Jurisdiction, threshold, sector carve-outs, builder vs. deployer distinction. Research the specific scoping rules in the regulation — don't assume.

  *Builder/deployer matters a lot here.* Many AI regimes impose different obligations on the entity that develops/provides the AI system versus the entity that deploys/uses it. Research which role the company occupies under each regime's definitions. Scope first; don't gap-analyze a law that doesn't apply.

- **When?** Effective date. Enforcement date (often different). Phase-in periods for specific provisions. Verify currency.

- **What's actually new?** Some "new" AI laws largely restate existing legal principles (consumer protection, anti-discrimination, sectoral risk management) applied to AI. Others create genuinely new obligations. Identify the delta from what you already do; don't restate the full text of the law.
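
The "does it apply?" question can be sketched as four checks with a third outcome for missing facts. This is a minimal sketch, assuming a single headcount threshold and a simple jurisdiction match; real regimes may use other thresholds or reach across borders. All names and values are hypothetical.

```python
from dataclasses import dataclass
from typing import Optional


@dataclass(frozen=True)
class Scope:  # hypothetical: filled in from the regulation's researched scoping rules
    jurisdiction: str
    covered_roles: frozenset[str]
    exempt_sectors: frozenset[str]
    min_headcount: int  # assumption: headcount is the only threshold


@dataclass(frozen=True)
class Company:  # hypothetical: filled in from the config
    jurisdictions: frozenset[str]
    roles: frozenset[str]  # role under THIS regime's definitions
    sector: str
    headcount: Optional[int]  # None when the fact is not known


def scope_check(scope: Scope, company: Company) -> tuple[str, list[str]]:
    """Return a verdict and the reasons behind it."""
    reasons = []
    if scope.jurisdiction not in company.jurisdictions:
        reasons.append("wrong jurisdiction")
    if not scope.covered_roles & company.roles:
        reasons.append("role not covered")
    if company.sector in scope.exempt_sectors:
        reasons.append("sector carve-out")
    if company.headcount is not None and company.headcount < scope.min_headcount:
        reasons.append("below threshold")
    if reasons:
        return "does not apply", reasons
    if company.headcount is None:
        # A missing fact is reported, never assumed either way.
        return "unclear", ["headcount unknown"]
    return "applies", []


scope = Scope("Jurisdiction A", frozenset({"builder"}), frozenset({"defense"}), 50)
deployer = Company(frozenset({"Jurisdiction A"}), frozenset({"deployer"}), "retail", 200)
print(scope_check(scope, deployer))
```

The reasons list supplies the `[reason]` in the "Doesn't apply" line; an "unclear" verdict means more facts are needed before scoping is done.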

### Step 2: Extract requirements

Read the regulation, guidance, or summary. List every substantive requirement:

| # | Requirement | Citation | Category |
|---|---|---|---|
| 1 | [requirement] | [section] | [see categories below] |

**Categories:**
- **Transparency** — disclosures to users, employees, or affected parties about AI use
- **Impact assessment** — required documentation before deployment
- **Human oversight** — mandatory human review, override, or appeals mechanisms
- **Accuracy / testing** — bias testing, accuracy documentation, validation
- **Governance** — registration, record-keeping, designated responsible persons
- **Vendor flow-down**: obligations you must pass down to AI vendors, or that AI vendors pass through to you
- **Prohibited practices** — outright bans on specific AI capabilities or uses
- **Rights** — what affected parties can request or invoke
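
Treating the categories as a closed set keeps the table consistent from one regulation to the next. The block is a sketch that renders extracted requirements into the table format above; the `Requirement` record, the renderer, and the sample rows and citations are hypothetical.

```python
from dataclasses import dataclass
from enum import Enum


class Category(Enum):
    TRANSPARENCY = "Transparency"
    IMPACT_ASSESSMENT = "Impact assessment"
    HUMAN_OVERSIGHT = "Human oversight"
    ACCURACY_TESTING = "Accuracy / testing"
    GOVERNANCE = "Governance"
    VENDOR_FLOW_DOWN = "Vendor flow-down"
    PROHIBITED = "Prohibited practices"
    RIGHTS = "Rights"


@dataclass(frozen=True)
class Requirement:  # hypothetical record
    text: str
    citation: str
    category: Category


def render_table(requirements: list[Requirement]) -> str:
    """Hypothetical helper: number the requirements and emit a markdown table."""
    lines = ["| # | Requirement | Citation | Category |", "|---|---|---|---|"]
    for n, req in enumerate(requirements, start=1):
        # Escape pipes so quoted regulatory text cannot break the columns.
        text = req.text.replace("|", "\\|")
        lines.append(f"| {n} | {text} | {req.citation} | {req.category.value} |")
    return "\n".join(lines)


# Fictional requirements and citations.
table = render_table([
    Requirement("Tell users they are interacting with AI", "s. 4", Category.TRANSPARENCY),
    Requirement("Offer an appeal to a human reviewer", "s. 6", Category.HUMAN_OVERSIGHT),
])
print(table)
```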

### Step 3: Diff against current state

For each requirement:

```markdown
### [Requirement #N]: [short name]

**Regulation says:** [requirement, quoted or paraphrased]

**We currently:** [what `~/.claude/plugins/config/claude-for-legal/ai-governance-legal/CLAUDE.md` / AI policy / use case registry / assessment
practice shows]

**Gap:** [None | Partial | Full]

**If partial/full — what's missing:** [specific — not "more documentation" but
"no human review step is documented for [use case category]"]

**Effort to close:** [Policy update only | Process change | Product/system change |
New assessment required | Vendor renegotiation | Registration / filing]

**Risk of non-compliance:** [penalty range, enforcement likelihood, reputational]
```
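
One way to make None / Partial / Full repeatable is to count how many in-scope use cases have the required control documented. This is a minimal sketch under that assumption; it does not judge whether a documented control is adequate, which stays a legal call. The function, control name, and use cases are hypothetical.

```python
def classify_gap(
    control: str, in_scope: list[str], documented: dict[str, set[str]]
) -> tuple[str, list[str]]:
    """Hypothetical helper: return (gap level, specific missing items).

    Assumption: the gap level is coverage of `control` across in-scope use cases.
    """
    missing = [uc for uc in in_scope if control not in documented.get(uc, set())]
    if not missing:
        gap = "None"  # also the result when no use case is in scope
    elif len(missing) == len(in_scope):
        gap = "Full"
    else:
        gap = "Partial"
    # Name each use case so the finding is specific rather than "more documentation".
    return gap, [f"no {control} is documented for {uc}" for uc in missing]


# Fictional registry: use case -> controls documented today.
registry = {
    "resume screening": {"bias testing"},
    "support chatbot": {"human review step", "user disclosure"},
}

gap, missing = classify_gap(
    "human review step", ["resume screening", "support chatbot"], registry
)
print(gap, missing)
```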

### Step 4: Prioritize

Not every gap is equal. Sort by:

1. **Hard deadline with teeth** — effective date + active enforcement + real penalties
2. **Prohibited practice** — if the gap is a prohibition, not a process requirement,
   that's the first priority regardless of enforcement date
3. **Effort-to-impact ratio** — updating policy language is cheap; adding human
   oversight to a deployed system is not
4. **Use case overlap** — gaps that affect multiple use cases in the registry are
   higher priority than single-use-case gaps
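
The criteria can be sketched as a single sort key, with prohibitions first because they outrank any enforcement date. The 1 to 5 effort and impact scores, the rule that a lower effort-to-impact ratio sorts earlier, and the sample gaps and dates are all assumptions made for illustration.

```python
from dataclasses import dataclass
from datetime import date
from typing import Optional


@dataclass(frozen=True)
class Gap:  # hypothetical record
    name: str
    prohibited: bool
    # Set only when there is a date, active enforcement, AND real penalties.
    hard_deadline: Optional[date]
    effort: int  # assumption: scored 1 (low) to 5 (high)
    impact: int  # assumption: scored 1 (low) to 5 (high)
    use_cases: int  # registry entries affected


def priority(gap: Gap) -> tuple[bool, date, float, int]:
    """Tuples compare left to right, so earlier fields dominate later ones."""
    return (
        not gap.prohibited,  # False sorts first, so prohibitions lead
        gap.hard_deadline or date.max,  # soonest first; no hard deadline last
        gap.effort / gap.impact,  # assumption: cheap, high-impact fixes first
        -gap.use_cases,  # wider overlap breaks remaining ties
    )


# Fictional gaps.
gaps = [
    Gap("policy wording", False, None, effort=1, impact=2, use_cases=1),
    Gap("registration", False, date(2030, 3, 1), effort=3, impact=3, use_cases=1),
    Gap("vendor flow-down", False, None, effort=2, impact=4, use_cases=3),
    Gap("banned capability", True, None, effort=5, impact=5, use_cases=1),
]

ranked = [g.name for g in sorted(gaps, key=priority)]
print(ranked)
```

A tuple key rather than a weighted score means no amount of low effort can push a process gap ahead of a prohibition.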

### Step 5: Remediation plan

```markdown
[WORK-PRODUCT HEADER — per plugin config ## Outputs — differs by role; see `## Who's using this`]

## Remediation Plan: [Regulation name]

**Effective date:** [date]
**Enforcement begins:** [date if different]
**Applies to us as:** [Builder / Deployer / Both]

### Must-do before enforcement

| Gap | Fix | Owner | Due | Status |
|---|---|---|---|---|
| [gap] | [specific fix] | [name] | [date] | [ ] |

### Should-do (important but not blocking enforcement)

[same table]

### Already compliant

[list of requirements where gap = None — useful context for the legal/executive
summary of where you actually stand]

### Accepted gaps (risk accepted, not fixing)

[if any — with documented rationale and who accepted the risk. Documenting accepted
risk is better governance than leaving it unaddressed silently.]
```
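
Each requirement should land in exactly one of the four sections. The block is a minimal sketch of that routing with hypothetical field names.

```python
from dataclasses import dataclass


@dataclass(frozen=True)
class Finding:  # hypothetical record
    name: str
    gap: str  # "None", "Partial", or "Full"
    blocks_enforcement: bool = False
    accepted_by: str = ""
    rationale: str = ""


def section_for(finding: Finding) -> str:
    """Hypothetical helper: pick the remediation plan section for one finding."""
    if finding.gap == "None":
        return "Already compliant"
    if finding.accepted_by or finding.rationale:
        # An accepted gap needs both a named acceptor and a documented rationale.
        if not (finding.accepted_by and finding.rationale):
            raise ValueError(f"{finding.name}: acceptance is incomplete")
        return "Accepted gaps"
    if finding.blocks_enforcement:
        return "Must-do before enforcement"
    return "Should-do"


# Fictional findings.
findings = [
    Finding("user disclosure", "None"),
    Finding("registration", "Full", blocks_enforcement=True),
    Finding("log retention", "Partial"),
    Finding("legacy tool testing", "Partial", accepted_by="GC", rationale="being retired"),
]

plan = {f.name: section_for(f) for f in findings}
print(plan)
```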

---

## Research the regulation before building the gap analysis

Do not rely on hardcoded reference tables for specific regimes. For each regulation in scope, research the currently operative text:

- Which obligations apply to the company's role (provider/builder, deployer, importer, distributor)?
- Which tier does the system fall into under the regime's own classification (prohibited / high-risk / limited-risk / minimal, or the regime's equivalent)?
- What are the live vs. phase-in dates for each obligation?
- Are there delegated acts, implementing acts, or regulator guidance that affect interpretation?
- For builder contexts: are there model-level obligations (technical documentation, training data transparency, copyright compliance, systemic-risk testing)?
- For prohibited-practice categories: check any use case in the registry that might touch them and flag as critical regardless of enforcement date.

Cite primary sources with pinpoint references. Flag ambiguity for attorney judgment.
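
Once role, tier, and prohibited categories are researched, each registry entry can be screened against them. The block is a sketch, assuming use cases carry capability labels that can be matched to the prohibited categories; the records, labels, and obligations are hypothetical, and a match is a flag for attorney review rather than a finding.

```python
from dataclasses import dataclass


@dataclass(frozen=True)
class UseCase:  # hypothetical registry entry
    name: str
    role: str  # builder, deployer, importer, or distributor
    tier: str  # under the regime's own classification
    capabilities: frozenset[str]  # assumption: labels assigned at triage


@dataclass(frozen=True)
class Obligation:  # hypothetical researched obligation
    summary: str
    roles: frozenset[str]
    tiers: frozenset[str]


def screen(
    use_case: UseCase, obligations: list[Obligation], prohibited: frozenset[str]
) -> tuple[bool, list[str]]:
    """Return (critical flag, obligations matching this role and tier)."""
    # No date check here: touching a prohibition is critical whenever it is enforced.
    critical = use_case.tier == "prohibited" or bool(use_case.capabilities & prohibited)
    applicable = [
        o.summary
        for o in obligations
        if use_case.role in o.roles and use_case.tier in o.tiers
    ]
    return critical, applicable


# Fictional regime content.
obligations = [
    Obligation("technical documentation", frozenset({"builder"}), frozenset({"high-risk"})),
    Obligation("human oversight", frozenset({"deployer"}), frozenset({"high-risk"})),
]
prohibited = frozenset({"capability-x"})

tool = UseCase("screening tool", "deployer", "high-risk", frozenset({"capability-x"}))
print(screen(tool, obligations, prohibited))
```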

> **No silent supplement.** If a research query to the configured legal research tool (Westlaw, EUR-Lex, regulator sites, or firm platform) returns few or no results for a regime's text, delegated act, or guidance, report what was found and stop. Do NOT fill the gap from web search or model knowledge without asking. Say: "The search returned [N] results from [tool]. Coverage appears thin for [regime / topic]. Options: (1) broaden the search query, (2) try a different research tool, (3) search the web — results will be tagged `[web search — verify]` and should be checked against the issuing authority before relying, or (4) flag as unverified and stop. Which would you like?" A lawyer decides whether to accept lower-confidence sources.
>
> **Source attribution tiering.** Tag every citation in the gap analysis with its source. For model-knowledge citations, use one of three tiers rather than a single blanket "verify" tag:
>
> - `[settled]` — stable, well-known statutory and regulatory references unlikely to have changed (e.g., GDPR Art. 22, the existence of Regulation (EU) 2024/1689 as the EU AI Act, Colorado AI Act as C.R.S. § 6-1-1701 et seq.). Still verify before filing, but lower priority.
> - `[verify]` — model-knowledge citations that are real but should be verified: specific delegated / implementing acts, regulator guidance, standards, enforcement actions, case holdings, thresholds, effective dates, phase-in provisions, harmonized-standards references.
> - `[verify-pinpoint]` — pinpoint citations (specific article numbers, annex references, subsection letters, paragraph numbers, standard-clause references) carry the highest fabrication risk and should ALWAYS be verified against a primary source. EU AI Act article numbers in particular shifted during consolidation; every pinpoint cite to the Act should be verified against the Official Journal text.
>
> Tool-retrieved citations keep their source tag (`[Westlaw]`, `[EUR-Lex]`, `[regulator site]`, or the MCP tool name); web-search citations remain `[web search — verify]`; user-supplied citations remain `[user provided]`. The tiering surfaces the real verification work — a reader who verifies everything verifies nothing. Never strip or collapse the tags.
>
> **For non-lawyer users, uncertain dates, thresholds, and phase-in provisions go in a confirm-list, not inline.** A `[verify]` tag on "effective February 1, 2026" reads as "effective February 1, 2026" to a non-lawyer who doesn't know what the tag means. Read `## Who's using this` in `~/.claude/plugins/config/claude-for-legal/ai-governance-legal/CLAUDE.md`. If Role is **Non-lawyer** and a date, deadline, phase-in, threshold, or effective-date assertion is uncertain (would carry `[verify]` or `[verify-pinpoint]` if inline), replace the inline assertion with "effective date: confirm with counsel" (or "threshold: confirm with counsel") and collect all uncertain items in a final gap-analysis section titled: "**Things I'm not certain about — ask your attorney to confirm before relying on this:**" with each item listed (what I said, what's uncertain, why it matters to the gap). Lawyer-role users keep the inline `[verify]` treatment.
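
The tagging and confirm-list rules can be sketched together: pick a tag from the citation's source, then decide by role whether an uncertain date or threshold stays inline. The tag strings come from the rules above; the function names, the `source` values, and the sample assertion are hypothetical.

```python
from dataclasses import dataclass

UNCERTAIN_TAGS = {"[verify]", "[verify-pinpoint]"}


def tag_for(source: str, settled: bool = False, pinpoint: bool = False) -> str:
    """Hypothetical helper: `source` is "web", "user", "model", or a tool name."""
    if source == "web":
        return "[web search \u2014 verify]"
    if source == "user":
        return "[user provided]"
    if source != "model":
        return f"[{source}]"  # tool-retrieved citations keep their source tag
    # Assumption: an explicit "settled" call overrides the pinpoint tier.
    if settled:
        return "[settled]"
    return "[verify-pinpoint]" if pinpoint else "[verify]"


@dataclass(frozen=True)
class Assertion:  # hypothetical record for a date or threshold claim
    kind: str  # "effective date" or "threshold"
    said: str
    tag: str
    uncertain: str
    why_it_matters: str


def render(assertions: list[Assertion], role: str) -> tuple[list[str], list[str]]:
    """Return (inline text, confirm-list items) for the reader's role."""
    inline, confirm = [], []
    for a in assertions:
        if role == "Non-lawyer" and a.tag in UNCERTAIN_TAGS:
            inline.append(f"{a.kind}: confirm with counsel")
            confirm.append(f"{a.said} {a.tag}; {a.uncertain}; {a.why_it_matters}")
        else:
            inline.append(f"{a.kind}: {a.said} {a.tag}")
    return inline, confirm


# Fictional assertion.
claims = [
    Assertion("effective date", "January 1, 2030", tag_for("model"),
              "may have been amended", "sets the must-do deadline"),
]
print(render(claims, "Non-lawyer"))
print(render(claims, "Lawyer"))
```

`settled` is checked before `pinpoint` because GDPR Art. 22 is listed as `[settled]` even though it is an article number. The tag travels into the confirm-list, so it is moved rather than stripped.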

---

## Integration with other skills

**From aia-generation:** AI impact assessments (AIAs) flag regulatory obligations for
specific systems. Those flags feed into this skill when a regulation is new or
coverage is uncertain.

**From use case triage:** When a newly triaged use case hits a regulatory trigger,
gap analysis runs on the specific requirement for that use case type.

**With the `regulatory-legal` plugin, if installed:** This skill is the manual
version. That plugin watches feeds and triggers this analysis automatically
when something relevant changes.

---

## Output

Save as a dated markdown doc. The remediation plan table becomes a tracker — update
status as items close.
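
A minimal sketch of the naming and tracking steps, assuming an ISO-date filename prefix and `[x]` as the closed marker. Both conventions, the helper names, and the sample rows are hypothetical.

```python
import re
from datetime import date


def report_filename(regulation: str, on: date) -> str:
    """Hypothetical naming scheme: ISO date first so files sort chronologically."""
    slug = re.sub(r"[^a-z0-9]+", "-", regulation.lower()).strip("-")
    return f"{on.isoformat()}-reg-gap-{slug}.md"


def close_item(plan: str, gap: str) -> str:
    """Mark the row whose first cell equals `gap` as closed (assumed marker: [x])."""
    lines = plan.splitlines()
    for i, line in enumerate(lines):
        cells = [cell.strip() for cell in line.strip().strip("|").split("|")]
        if cells[0] == gap and cells[-1] == "[ ]":
            # Split on the last "[ ]" so only the Status column changes.
            head, _, tail = line.rpartition("[ ]")
            lines[i] = f"{head}[x]{tail}"
    return "\n".join(lines)


# Fictional tracker rows.
tracker = (
    "| Gap | Fix | Owner | Due | Status |\n"
    "|---|---|---|---|---|\n"
    "| registration | file form | A. Owner | 2030-03-01 | [ ] |\n"
    "| disclosure | update notice | B. Owner | 2030-04-01 | [ ] |"
)

print(report_filename("EU AI Act high-risk provisions", date(2030, 1, 15)))
print(close_item(tracker, "registration"))
```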

If the gap analysis concludes "no gaps, we're compliant," still write the doc. It's
evidence that you looked, and a useful baseline when the regulation is amended.

**Cite check before relying on this.** Citations here were generated by an AI model and have not been verified against primary sources. Before relying on any citation — statute, regulation, delegated act, guidance, or case — run a verification pass against a legal research tool (Westlaw, CourtListener, or your firm's platform) for accuracy, currency, and subsequent history. Fabricated or misquoted citations in filed materials have resulted in sanctions. Source tags on each citation (e.g., `[EUR-Lex]`, `[web search — verify]`) show where it came from; `verify` tags carry higher fabrication risk and should be checked first.

---

## Close with the next-steps decision tree

End with the next-steps decision tree per CLAUDE.md `## Outputs`. Customize the options to what this skill just produced — the five default branches (draft the X, escalate, get more facts, watch and wait, something else) are a starting point, not a lock-in. The tree is the output; the lawyer picks.

## What this skill does not do

- It doesn't interpret ambiguous regulatory language authoritatively. The EU AI Act
  in particular has significant interpretive questions that aren't resolved yet.
  When the reg is genuinely ambiguous: say so, state the conservative read, and
  flag for outside counsel if the issue is material.
- It doesn't track regulatory changes proactively. It runs when you point it at a
  change. For proactive monitoring, see the `regulatory-legal` plugin, if the plugin is installed.
- It doesn't implement fixes. It plans them.
- It doesn't substitute for sector-specific legal counsel where specialized knowledge
  is required (healthcare AI, financial services model risk management, etc.).
