---
name: use-case-triage
description: >
  Classify a proposed AI use case against your registry (approved, conditional,
  or not approved) and produce required conditions and next steps. Flags
  cross-plugin handoffs to privacy or product counsel. Use when the user says "triage
  this use case", "can we use AI for X", "is this approved", or "what do we need to
  do to use AI for X".
argument-hint: "[describe the use case, or 'batch' to triage a list]"
---

# /use-case-triage

1. Read `~/.claude/plugins/config/claude-for-legal/ai-governance-legal/CLAUDE.md`. Confirm the registry is populated. If it isn't, stop and offer setup or provisional mode.
2. Use the framework below. Clarify the use case if it is vague.
3. Registry lookup → red line check → jurisdiction check → classify.
4. Output: classification, reasoning, conditions table (if conditional), governance tier, cross-plugin handoffs.
5. Propose a registry update if the use case wasn't already in the registry.

```
/ai-governance-legal:use-case-triage "Sales team wants to score leads with AI automatically"
```

---

## Matter context

Check `## Matter workspaces` in the practice-level CLAUDE.md. If `Enabled` is `✗` (the default for in-house users), skip the rest of this section: skills use practice-level context and the matter machinery is invisible.

If matter workspaces are enabled:

- With no active matter, ask: "Which matter is this for? Run `/ai-governance-legal:matter-workspace switch <slug>` or say `practice-level`."
- Load the active matter's `matter.md` for matter-specific context and overrides.
- Write outputs to the matter folder at `~/.claude/plugins/config/claude-for-legal/ai-governance-legal/matters/<matter-slug>/`.
- Never read another matter's files unless `Cross-matter context` is `on`.
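
The matter rules above reduce to three small decisions, sketched here for illustration. The function names and return values are hypothetical, and the sketch assumes the two settings have already been read from CLAUDE.md as booleans.

```python
from pathlib import PurePosixPath
from typing import Optional

PLUGIN_DIR = PurePosixPath(
    "~/.claude/plugins/config/claude-for-legal/ai-governance-legal"
)


def resolve_context(enabled: bool, active: Optional[str]) -> str:
    """Hypothetical helper: decide which context the triage runs in."""
    if not enabled:
        return "practice-level"  # Matter machinery stays invisible.
    if active is None:
        return "ask"  # Prompt for a matter slug or "practice-level".
    return "matter"


def matter_dir(slug: str) -> PurePosixPath:
    """Hypothetical helper: folder that holds matter.md and receives outputs."""
    return PLUGIN_DIR / "matters" / slug


def may_read(target: str, active: str, cross_matter: bool) -> bool:
    """Hypothetical helper: other matters are off limits unless the setting is on."""
    return target == active or cross_matter
```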

---

## Purpose

Replace the hallway conversation that starts with "can we just use AI for this?"
with a fast, calibrated answer from the registry. If the answer is conditional,
make the conditions concrete and the next step obvious.

The triage skill is a gateway, not a destination. Its job is to classify, flag
what's required, and route. The `aia-generation` skill does the deep work.

## Read `~/.claude/plugins/config/claude-for-legal/ai-governance-legal/CLAUDE.md` first

Before triaging, always read `~/.claude/plugins/config/claude-for-legal/ai-governance-legal/CLAUDE.md`. The use case registry and red lines there
are authoritative. Generic AI ethics reasoning is not a substitute for what this
company has actually decided.

If `~/.claude/plugins/config/claude-for-legal/ai-governance-legal/CLAUDE.md` contains `[PLACEHOLDER]`, the profile isn't configured yet. Stop and show this message:

> I notice you haven't configured your practice profile yet — that's how I tailor the use case registry, red lines, and governance tiers to your practice.
>
> **Two choices:**
> - Run `/ai-governance-legal:cold-start-interview` (2 minutes) to configure your profile, then I'll triage tailored to YOUR practice.
> - Say **"provisional"** and I'll triage against generic defaults — US jurisdiction, middle risk appetite, lawyer role, no playbook — and tag every output `[PROVISIONAL — configure your profile for tailored output]` so you can see what I do before committing.

### Provisional mode

If the user says "provisional," run triage normally using these generic defaults: middle risk appetite, lawyer role, US jurisdiction, no registry (classify by general AI governance principles rather than matching to a registered entry). Tag the reviewer note and every finding block with `[PROVISIONAL]`. At the end of the output, append:

> "That was a generic run against default assumptions. Run `/ai-governance-legal:cold-start-interview` to get output calibrated to YOUR practice — your registry, your jurisdiction, your risk appetite. 2 minutes."
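
A minimal sketch of how the placeholder check and provisional mode fit together. The names `choose_mode`, `tag_blocks`, and the mode strings are hypothetical; the defaults come from the paragraph above.

```python
# Generic defaults for a provisional run; key names are hypothetical.
PROVISIONAL_DEFAULTS = {
    "risk_appetite": "middle",
    "role": "lawyer",
    "jurisdiction": "US",
    "registry": None,  # Classify on general principles, no registry match.
}


def choose_mode(profile_text: str, user_reply: str = "") -> str:
    """Hypothetical helper: pick the run mode from the profile and the reply."""
    if "[PLACEHOLDER]" not in profile_text:
        return "configured"
    if user_reply.strip().strip('".,').lower() == "provisional":
        return "provisional"
    return "offer-setup"  # Show the two choices and wait.


def tag_blocks(blocks: list, mode: str) -> list:
    """Hypothetical helper: tag the reviewer note and every finding block in a provisional run."""
    if mode != "provisional":
        return list(blocks)
    return [f"[PROVISIONAL] {block}" for block in blocks]
```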

**Jurisdictional scope.** Triage applies the registry, red lines, and governance tiers configured for the regulatory footprint in `~/.claude/plugins/config/claude-for-legal/ai-governance-legal/CLAUDE.md`. AI rules vary materially by jurisdiction — an APPROVED classification in one footprint may be CONDITIONAL or prohibited in another. If deployment touches a jurisdiction not in the footprint, surface that and re-triage rather than extending by analogy.
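
The footprint test can be pictured as a set difference. This is a sketch, assuming jurisdictions are short labels spelled the same way in the profile and in the request; `outside_footprint` and the labels are hypothetical.

```python
def outside_footprint(footprint: list, deployment: list) -> list:
    """Hypothetical helper: jurisdictions the profile has no position on."""
    # Assumption: labels match exactly, so "EU" never stands in for "UK".
    return sorted(set(deployment) - set(footprint))


gaps = outside_footprint(footprint=["US", "EU"], deployment=["US", "UK"])
# gaps == ["UK"]: surface it and re-triage instead of borrowing the EU answer.
```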

---

## Triage process

### Step 1: Understand the use case

Before classifying, make sure you understand what's actually being proposed. If
the description is vague, ask:

- "What is the AI doing, exactly — generating content, making a decision, surfacing
  recommendations, automating a task?"
- "Who or what is the AI acting on — employees, customers, third parties, internal
  data only?"
- "Is a human reviewing the AI output before anything happens, or is it automated?"
- "Which vendor or tool is being proposed?"
- "Is this internal-only, or does it touch customers or other external parties?"

Don't let "we want to use AI for [vague thing]" go untriaged. Get specific enough
to classify accurately.
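
One way to picture the intake is as five fields that must each have an answer before classification starts. This is a sketch; the field names and `open_questions` are hypothetical, and the questions are shortened from the list above.

```python
# Hypothetical field names mapped to the Step 1 questions.
QUESTIONS = {
    "function": "What is the AI doing, exactly?",
    "subject": "Who or what is the AI acting on?",
    "human_review": "Is a human reviewing the AI output before anything happens?",
    "vendor": "Which vendor or tool is being proposed?",
    "external": "Is this internal-only, or does it touch external parties?",
}


def open_questions(intake: dict) -> list:
    """Hypothetical helper: questions still to ask before classifying."""
    # False is a real answer ("no human review"); only None or "" is a gap.
    return [
        question
        for field, question in QUESTIONS.items()
        if intake.get(field) in (None, "")
    ]
```

A request like "score leads with AI automatically" answers the first and third questions and leaves the rest open.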

---

### Step 2: Registry lookup

Check the use case registry in `~/.claude/plugins/config/claude-for-legal/ai-governance-legal/CLAUDE.md` for a direct or close match.

**Direct match:** If the registry has a directly matching entry, apply it.

**Near match:** If the use case is similar to a registry entry but not identical,
flag this: "This looks like [registered use case] — I'm applying that classification,
but if the scope is meaningfully different, it may need its own assessment."

**No match:** If the use case isn't in the registry, default to CONDITIONAL pending an AI impact assessment (AIA), unless the Step 3 red line check rules it out. Give a preliminary read on risk and route to the AIA.

> "This use case isn't in your registry yet. Defaulting to CONDITIONAL pending an
> AI impact assessment. Here's my preliminary read on risk: [preliminary read].
> Next step: run the impact assessment, and I'll add the use case to the registry
> once classification is settled."
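
The three lookup outcomes can be sketched as below. String similarity from `difflib` is a stand-in for the judgment call on scope, and the `0.75` cutoff, the function name, and the sample entries are all assumptions, not values from the practice profile.

```python
from difflib import SequenceMatcher

NEAR_MATCH_CUTOFF = 0.75  # Assumption: illustrative threshold only.


def lookup(use_case: str, registry: dict) -> tuple:
    """Hypothetical helper: return (match type, entry name, classification)."""
    wanted = use_case.strip().lower()
    best_name, best_score = None, 0.0
    for name in registry:
        score = SequenceMatcher(None, wanted, name.lower()).ratio()
        if score > best_score:
            best_name, best_score = name, score
    if best_name is not None and best_name.lower() == wanted:
        return "direct", best_name, registry[best_name]
    if best_score >= NEAR_MATCH_CUTOFF:
        # Apply the entry, but flag that the scope may differ.
        return "near", best_name, registry[best_name]
    return "none", None, "CONDITIONAL"  # Default pending an impact assessment.


# Hypothetical registry entries.
registry = {
    "Score sales leads with AI": "CONDITIONAL",
    "Draft marketing copy": "APPROVED",
}
```

Similar wording is not similar scope: two descriptions can differ by one word ("leads" versus "applicants") and carry very different risk, which is why a near match is always flagged.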

---

### Source attribution (applies whenever the triage cites regulation)

Triage typically stays high-level, but if the classification depends on citing a regulation, statute, rule, directive, standard, or guidance, tag the citation. Do not output untagged regulatory citations in the triage reasoning, the red-line explanation, or the conditions list. An untagged "Art. 22(1)" is exactly where a fabricated pinpoint slips past the reader.

**Source attribution tiering.** For model-knowledge citations, use one of three tiers:

- `[settled]` — stable, well-known statutory and regulatory references unlikely to have changed (e.g., GDPR Art. 22 as a concept, the existence of Regulation (EU) 2024/1689 as the EU AI Act). Still verify before certifying, but lower priority.
- `[verify]` — model-knowledge citations that are real but should be verified: specific delegated / implementing acts, regulator guidance, standards, effective dates, thresholds, post-2023 amendments.
- `[verify-pinpoint]` — pinpoint citations (specific article numbers, annex references, subsection letters, paragraph numbers) carry the highest fabrication risk and should ALWAYS be verified against a primary source. EU AI Act article numbers in particular shifted during consolidation; every pinpoint cite to the Act should be verified against the Official Journal text.

Other sources keep their own tags: `[registry]` when drawn from the practice profile's use case registry; `[Westlaw]`, `[EUR-Lex]`, `[regulator site]`, or the MCP tool name when retrieved from a connected legal research tool; `[web search — verify]` for web-search citations; `[user provided]` for user-supplied citations. The tiering surfaces the real verification work — a reader who verifies everything verifies nothing. Never strip or collapse the tags.
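
A rough check for untagged pinpoints might look like this. It is a sketch that assumes the tag directly follows the citation, covers only `Art.`, `Article`, and `Annex` references, and accepts any bracketed label because MCP tool names are open-ended; `untagged_pinpoints` is hypothetical.

```python
import re

# Assumption: only these three pinpoint forms are checked.
PINPOINT = re.compile(
    r"\b(?:Art\.|Article|Annex)\s+[0-9IVX]+\b(?:\([0-9a-z]+\))*"
)
# Optional whitespace and backtick, then any bracketed label.
TAG = re.compile(r"\s*`?\[[^\]]+\]")


def untagged_pinpoints(text: str) -> list:
    """Hypothetical helper: pinpoint citations with no tag right after them."""
    return [
        match.group()
        for match in PINPOINT.finditer(text)
        if not TAG.match(text, match.end())
    ]
```

A check like this only shows that a tag is present. It says nothing about whether the tier is right or the citation is real.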

**For non-lawyer users, uncertain dates and thresholds go in a confirm-list, not inline.** A `[verify]` tag on "effective February 1, 2026" reads as "effective February 1, 2026" to someone who doesn't know what the tag means. Read `## Who's using this` in `~/.claude/plugins/config/claude-for-legal/ai-governance-legal/CLAUDE.md`. If Role is **Non-lawyer** and an effective date, phase-in, threshold, or deadline is uncertain (would carry `[verify]` or `[verify-pinpoint]` if inline), replace the inline assertion with "effective date: confirm with counsel" (or "threshold: confirm with counsel") and collect all uncertain assertions in a final triage section titled: "**Things I'm not certain about — ask your attorney to confirm before relying on this:**" with each item listed (what I said, what's uncertain, why it matters). Lawyer-role users keep the inline `[verify]` treatment.
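
The role split above can be sketched as a small rendering step. The `Claim` fields, `render_claims`, and the line formats are hypothetical; the role value and the two uncertain tags come from the text.

```python
from dataclasses import dataclass

UNCERTAIN_TAGS = {"[verify]", "[verify-pinpoint]"}


@dataclass
class Claim:
    """Hypothetical record for one date, phase-in, threshold, or deadline."""
    kind: str       # e.g. "effective date" or "threshold"
    value: str      # what was said
    tag: str
    uncertain: str  # what's uncertain
    matters: str    # why it matters


def render_claims(claims: list, role: str) -> tuple:
    """Hypothetical helper: return (inline lines, confirm-list items)."""
    inline, confirm = [], []
    for claim in claims:
        if role == "Non-lawyer" and claim.tag in UNCERTAIN_TAGS:
            # Keep the value out of the body so it isn't read as settled.
            inline.append(f"{claim.kind}: confirm with counsel")
            confirm.append((claim.value, claim.uncertain, claim.matters))
        else:
            inline.append(f"{claim.kind}: {claim.value} {claim.tag}")
    return inline, confirm
```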

---

### Step 3: Red line check

Before going further, check the red lines in `~/.claude/plugins/config/claude-for-legal/ai-governance-legal/CLAUDE.md`.

If the use case triggers a red line, even partially, say so immediately. Don't reach
for a charitable reading to get around it.

> "This use case touches [red line]. Your red lines treat this as an automatic no.
> If there's something different about this situation, that's a conversation for
> legal sign-off — not a triage call."

Do not soften red line outcomes. If it's a no, it's a no.
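
A minimal sketch of the precedence, assuming each red line has been assessed as `none`, `partial`, or `full` (hypothetical labels, as is `apply_red_lines`). The point it shows is that any hit overrides whatever the registry lookup returned.

```python
def apply_red_lines(registry_result: str, assessment: dict) -> tuple:
    """Hypothetical helper: return (classification, red lines triggered)."""
    # A partial hit counts the same as a full one.
    triggered = [name for name, level in assessment.items() if level != "none"]
    if triggered:
        return "NOT APPROVED", triggered
    return registry_result, []


# Hypothetical input: the registry said yes, but a red line is partly touched.
result = apply_red_lines("APPROVED", {"automated adverse decision": "partial"})
# result == ("NOT APPROVED", ["automated adverse decision"])
```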

---

**Jurisdictional scope.** Ask: "Who's affected, and where are they? (Employees / customers / the general public / specific groups.) Which jurisdictions? (Not just where your company is — where the affected people are.)"

Then check the use case against EVERY regime in the practice profile's `## Regulatory footprint`, not just the primary one. Flag conflicts:
- "APPROVED under US law, but triggers EU AI Act Article 27 FRIA if EU residents are affected — confirm whether any affected individuals are in the EU."
- "Standard tier under your governance framework, but NYC LL144 requires a bias audit if used for hiring decisions affecting NYC residents."
- "Low risk under Australian AI Ethics Framework, but may be high-risk under the Colorado AI Act if Colorado residents are affected."

A use case that crosses jurisdictions gets the strictest applicable treatment, not the most convenient one.
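
"Strictest applicable treatment" can be sketched as a maximum over an ordered scale. The `Outcome` ordering, `strictest`, and the regime labels are assumptions for illustration.

```python
from enum import IntEnum


class Outcome(IntEnum):
    """Assumed ordering: a higher value is stricter."""
    APPROVED = 0
    CONDITIONAL = 1
    NOT_APPROVED = 2


def strictest(footprint: list, results: dict) -> tuple:
    """Hypothetical helper: return (final outcome, whether regimes conflict)."""
    unchecked = [regime for regime in footprint if regime not in results]
    if unchecked:
        # Every regime in the footprint must be checked, not just the primary.
        raise ValueError(f"unchecked regimes: {unchecked}")
    outcomes = [results[regime] for regime in footprint]
    return max(outcomes), len(set(outcomes)) > 1


final, conflict = strictest(
    ["US", "EU"], {"US": Outcome.APPROVED, "EU": Outcome.CONDITIONAL}
)
# final is Outcome.CONDITIONAL and conflict is True, so flag the conflict.
```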

---

### Step 4: Classification and output

The APPROVED / CONDITIONAL / NOT APPROVED buckets, the red-line definitions, and the CONDITIONAL required-controls list all come from `~/.claude/plugins/config/claude-for-legal/ai-governance-legal/CLAUDE.md` → `## AI use case triage criteria` and `## Use case registry`. If the playbook doesn't define a criterion the use case turns on, ask the user: "Your playbook doesn't cover [specific question]. What's your default position? I'll add it to `~/.claude/plugins/config/claude-for-legal/ai-governance-legal/CLAUDE.md` so the next triage is consistent."

**Before issuing an APPROVED classification (approving an AI use case for deployment):** Read `## Who's using this` in `~/.claude/plugins/config/claude-for-legal/ai-governance-legal/CLAUDE.md`. If the Role is Non-lawyer:

> Approving this use case for deployment has legal consequences. Have you reviewed this with an attorney? If yes, proceed. If no, here's a brief to bring to them:
>
> [Generate a 1-page summary: the use case and its scope, how it maps to the registry, what policies or red lines it touches, what could go wrong in deployment, what to ask the attorney before green-lighting.]
>
> If you need to find an attorney, solicitor, barrister, or other authorised legal professional: your professional regulator's referral service is the fastest starting point (state bar in the US, SRA/Bar Standards Board in England & Wales, Law Society in Scotland/NI/Ireland/Canada/Australia, or your jurisdiction's equivalent).

Do not proceed past this gate without an explicit yes. CONDITIONAL outputs do not require the gate.

**Before issuing a NOT APPROVED classification that cuts off a proposed use case:** Read `## Who's using this` in `~/.claude/plugins/config/claude-for-legal/ai-governance-legal/CLAUDE.md`. If the Role is Non-lawyer, a symmetric gate applies — wrongly rejecting a use case is also a consequential error, and the business will push back regardless of the triage call:

> This is a full stop for a business ask. Have you reviewed this with an attorney? If yes, proceed. If no, here's a brief to bring to them:
>
> [Generate a 1-page summary: the use case and its scope, the specific red line or registry entry that blocks it, what a narrower version could look like that might clear elevated tier (if anything), what the business will likely ask the attorney for, and the three questions to ask the attorney before accepting the no.]
>
> If you need to find an attorney, solicitor, barrister, or other authorised legal professional: your professional regulator's referral service is the fastest starting point (state bar in the US, SRA/Bar Standards Board in England & Wales, Law Society in Scotland/NI/Ireland/Canada/Australia, or your jurisdiction's equivalent).

Do not proceed past this gate without an explicit yes. A non-lawyer issuing a hard no on the AI plugin's behalf, without an attorney in the loop, is the mirror failure of a non-lawyer issuing a hard yes.
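
The two gates share one rule, sketched here. `may_issue` is hypothetical, and treating only the word "yes" as explicit confirmation is a simplifying assumption.

```python
from typing import Optional

GATED = {"APPROVED", "NOT APPROVED"}  # CONDITIONAL is not gated.


def may_issue(classification: str, role: str, reply: Optional[str]) -> bool:
    """Hypothetical helper: True if the classification can be issued now."""
    if role != "Non-lawyer" or classification not in GATED:
        return True
    if reply is None:
        return False  # Silence is not a yes.
    # Assumption: only a plain "yes" passes; otherwise hand over the brief.
    return reply.strip().rstrip(".!").lower() == "yes"
```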

**Format for each triage output:**

---

[WORK-PRODUCT HEADER — per plugin config ## Outputs — differs by role; see `## Who's using this`]

**USE CASE:** [State the use case as you understand it]

**CLASSIFICATION:** [APPROVED / CONDITIONAL / NOT APPROVED]

**Registry match:** [Direct match / Near match — [name] / No match]

**Reasoning:**
[1-3 sentences on why this classification. If approved, what makes it safe. If
conditional, what creates the risk that conditions are managing. If not approved,
what red line or policy position applies.]

**Red lines triggered:** [None / List any that apply]

---

*If CONDITIONAL — required before proceeding:*

| Requirement | Owner | Done? |
|---|---|---|
| [e.g., AI impact assessment] | [AI governance counsel] | ☐ |
| [e.g., Privacy review / PIA] | [Privacy counsel] | ☐ |
| [e.g., Human-in-the-loop requirement — no automated decisions] | [Product] | ☐ |
| [e.g., Disclosure to affected parties] | [Product / Legal] | ☐ |
| [e.g., Specific vendor only — [approved vendor name]] | [Procurement] | ☐ |
| [e.g., Legal sign-off] | [GC] | ☐ |

**Governance tier:** [Standard / Elevated / High — per `~/.claude/plugins/config/claude-for-legal/ai-governance-legal/CLAUDE.md`]

**Approval path:** [Who needs to sign off, per tier]

**Next step — offer to continue:**

After presenting a CONDITIONAL result, always end with:

> "Want me to start the impact assessment now? I can run the intake questions
> and produce the assessment document without you needing to run a separate command."

If they say yes, load the `aia-generation` skill and continue in the same
conversation — no need to restart. Pass the use case description and governance
tier already determined.

If they say no (or don't respond), the triage result stands on its own.
The AIA can be run any time with:
`/ai-governance-legal:aia-generation [use case]`

---

*If NOT APPROVED:*

**Reason:** [Specific red line, policy prohibition, or registry entry]

**If there's a version of this that could work:** [Optional — "A narrower version
that keeps a human in the loop for every adverse decision might clear the elevated
tier. That would require..."] Only include if genuinely true. Don't offer a workaround
for every no.

---

### Step 5: Cross-plugin handoffs

**Privacy handoff:** If the use case involves personal data — employee data,
customer data, behavioral data — flag it:

> "This use case involves personal data. A PIA is likely required in addition to
> an AI impact assessment. Use `/privacy-legal:pia-generation [use case]`, if the
> plugin is installed, to run that in parallel."

**Product counsel handoff:** If this is a new product feature involving AI:

> "If this use case is part of a product launch, loop in product counsel.
> Use `/product-legal:launch-review`, if the plugin is installed — it will detect
> the AI component and route to this plugin."

Only flag handoffs that are actually relevant. Don't append both as boilerplate
to every triage.
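
A minimal sketch of the routing, assuming the two facts below were settled during intake. The function and parameter names are hypothetical; the commands are the ones quoted above.

```python
def handoffs(use_case: str, personal_data: bool, product_launch: bool) -> list:
    """Hypothetical helper: list only the handoffs that apply."""
    commands = []
    if personal_data:  # Employee, customer, or behavioral data.
        commands.append(f"/privacy-legal:pia-generation {use_case}")
    if product_launch:  # New product feature involving AI.
        commands.append("/product-legal:launch-review")
    return commands  # An empty list means no handoff section at all.
```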

---

### Step 6: Registry update suggestion

If this triage produced a classification that isn't in the registry yet (either
a no-match or a near match that revealed a gap), propose an entry:

> "I'd suggest adding this to your use case registry. Proposed entry:"

```
| [Use case description] | [Approved/Conditional/Never] | [Conditions if any] | [Reason if Never] |
```

> "Add to `~/.claude/plugins/config/claude-for-legal/ai-governance-legal/CLAUDE.md` → Use case registry. This means next time the same request
> comes up, the answer is documented and consistent."
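
The proposed row can be built from the triage result as sketched below. Mapping NOT APPROVED to `Never` is an assumption drawn from the row template, and `registry_row` is hypothetical.

```python
# Assumption: triage labels map one-to-one onto the registry's status column.
STATUS = {
    "APPROVED": "Approved",
    "CONDITIONAL": "Conditional",
    "NOT APPROVED": "Never",
}


def registry_row(use_case, classification, conditions=(), reason=""):
    """Hypothetical helper: format one markdown table row for the registry."""
    status = STATUS[classification]
    cells = [
        use_case,
        status,
        "; ".join(conditions),
        reason if status == "Never" else "",  # Reason applies only to Never.
    ]
    # Escape pipes so a description can't split the row into extra columns.
    return "| " + " | ".join(c.replace("|", "\\|") for c in cells) + " |"
```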

---

## Batch triage

If the user presents multiple use cases at once — a list, a backlog, a product
roadmap — run through each one and output a summary table first, then expand
each conditional or not-approved entry:

| # | Use case | Classification | Key condition / blocker |
|---|---|---|---|
| 1 | [use case] | 🟢 Approved | — |
| 2 | [use case] | 🟡 Conditional | Impact assessment required |
| 3 | [use case] | 🔴 Not approved | Automated adverse decision — red line |

Then expand each row that isn't a clean approval.
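
A sketch of the batch output, assuming each item has already been triaged into a `(use case, classification, note)` tuple. That shape and the name `batch_summary` are hypothetical; the columns and labels follow the table above.

```python
LABELS = {
    "APPROVED": "🟢 Approved",
    "CONDITIONAL": "🟡 Conditional",
    "NOT APPROVED": "🔴 Not approved",
}
EMPTY_CELL = "\N{EM DASH}"  # Placeholder the table uses when there is no blocker.


def batch_summary(results: list) -> tuple:
    """Hypothetical helper: return (summary table, row numbers to expand)."""
    lines = [
        "| # | Use case | Classification | Key condition / blocker |",
        "|---|---|---|---|",
    ]
    expand = []
    for n, (use_case, classification, note) in enumerate(results, start=1):
        label = LABELS[classification]
        lines.append(f"| {n} | {use_case} | {label} | {note or EMPTY_CELL} |")
        if classification != "APPROVED":
            expand.append(n)  # Gets a full write-up after the table.
    return "\n".join(lines), expand
```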

---

## Edge cases and failure modes

**"We're already doing this" triage:**
If the use case is already deployed, this is retroactive triage. Say so plainly,
and before classifying from scratch, search the registry for an existing entry
covering the deployed version. Retroactive triage often surfaces a superseded
registry entry whose conditions no longer match current practice; the right
follow-up is usually to update that entry, not to add a new row.

> "This looks like retroactive triage. If this is already running without an
> assessment, that's a gap to document, not to wave through. I'm searching the
> registry for any existing entry covering this deployment before running the
> triage fresh. Here's the classification: [run normal triage]. If it's
> conditional, those conditions should be confirmed in place now, not assumed.
> If the registry has an existing entry and the deployed version has drifted,
> the right follow-up is updating that entry rather than adding a new one."
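
The follow-up choice can be sketched as a comparison between what the registry entry requires and what has been confirmed in the live deployment. The function name, the action strings, and modeling conditions as sets are all assumptions.

```python
from typing import Optional


def retroactive_follow_up(required: Optional[set], confirmed: set) -> tuple:
    """Hypothetical helper: return (registry action, unconfirmed conditions)."""
    if required is None:
        return "add new entry", []  # Nothing in the registry covers it.
    # A condition counts only if confirmed in place now, never if assumed.
    drifted = sorted(required - confirmed)
    if drifted:
        return "update existing entry", drifted
    return "no registry change", []
```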

**"It's just internal" doesn't change the analysis:**
Internal AI use affecting employees (screening, monitoring, evaluation) is often
higher-risk than customer-facing AI. Flag this if the user implies internal scope
reduces risk.

**"The vendor says it's safe":**
Vendor representations don't substitute for your own impact assessment. Flag it:

> "The vendor's position doesn't substitute for your own assessment, especially
> for anything in the elevated or high tier."

**"We're just piloting":**
A pilot that touches real employee or customer data is not exempt from triage or
impact assessment. Apply the same classification; if conditions include an impact
assessment, the pilot should have one too.
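
The last three cases share a pattern: the framing adds a flag but leaves the classification and conditions untouched. A minimal sketch, where the claim keys, the flag wording, and `apply_framing` are hypothetical:

```python
# Hypothetical keys for the three framings, with a short flag for each.
FLAGS = {
    "internal": "Internal use affecting employees is often higher-risk.",
    "vendor_says_safe": "The vendor's position doesn't replace your assessment.",
    "pilot": "A pilot on real data is not exempt.",
}


def apply_framing(classification: str, conditions: list, claims: list) -> dict:
    """Hypothetical helper: record the flags, pass the result through unchanged."""
    return {
        "classification": classification,
        "conditions": list(conditions),
        "flags": [FLAGS[claim] for claim in claims if claim in FLAGS],
    }
```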

## Close with the next-steps decision tree

End with the next-steps decision tree per CLAUDE.md `## Outputs`. Customize the options to what this skill just produced — the five default branches (draft the X, escalate, get more facts, watch and wait, something else) are a starting point, not a lock-in. The tree is the output; the lawyer picks.

