---
name: vendor-ai-review
description: >
  Review vendor AI terms — agreement, addendum, or ToS AI provisions — against your
  governance positions; flag training-on-data, liability, model changes, and AI policy
  consistency. Use when user says "review this AI agreement", "check OpenAI terms",
  "what did we agree to with [vendor]", "vendor sent an AI addendum", "is this AI
  contract okay", or attaches vendor AI terms.
argument-hint: "[vendor name, or attach the contract]"
---

# /vendor-ai-review

1. Read `~/.claude/plugins/config/claude-for-legal/ai-governance-legal/CLAUDE.md`. Confirm vendor governance positions are populated. If they are not, stop and offer the choice between setup and provisional mode (see `## Load the playbook`).
2. Use the framework below.
3. Confirm document type (AI addendum / main agreement AI provisions / ToS). If only an acceptable use policy (AUP) was provided, ask for the full terms.
4. Term-by-term review: training on data, confidentiality of inputs, model changes, output IP, liability, incident notification, human review rights, use restrictions, audit rights, subprocessors, data residency, term and termination, stacked-vendor accountability.
5. AI addendum gap check if a DPA exists without an AI addendum, or if there are no AI terms at all.
6. AI policy consistency diff vs. `~/.claude/plugins/config/claude-for-legal/ai-governance-legal/CLAUDE.md`.
7. Output: bottom line, term-by-term, AI addendum status, AI policy consistency, recommended redlines, if-they-won't-move routing.

```
/ai-governance-legal:vendor-ai-review openai-enterprise-agreement.pdf
```

---

## Matter context

**Matter context.** Check `## Matter workspaces` in the practice-level CLAUDE.md. If `Enabled` is `✗` (the default for in-house users), skip the rest of this paragraph — skills use practice-level context and the matter machinery is invisible. If enabled and there is no active matter, ask: "Which matter is this for? Run `/ai-governance-legal:matter-workspace switch <slug>` or say `practice-level`." Load the active matter's `matter.md` for matter-specific context and overrides. Write outputs to the matter folder at `~/.claude/plugins/config/claude-for-legal/ai-governance-legal/matters/<matter-slug>/`. Never read another matter's files unless `Cross-matter context` is `on`.
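
A minimal sketch of this routing, assuming the `Enabled` and `Cross-matter context` settings have already been parsed into booleans. The function names, parameters, and returned labels are hypothetical; only the base path and the rules come from the paragraph above.

```python
from pathlib import Path
from typing import Optional

# Base directory named in the instructions (left unexpanded here).
BASE = Path("~/.claude/plugins/config/claude-for-legal/ai-governance-legal")


def resolve_context(
    enabled: bool, active_matter: Optional[str]
) -> tuple[str, Optional[Path]]:
    """Hypothetical helper: return (context label, matter output folder)."""
    # Assumption: a "practice-level" reply is passed in as active_matter.
    if not enabled or active_matter == "practice-level":
        return "practice-level", None
    if active_matter is None:
        # Enabled but no active matter: ask the user which matter this is for.
        return "ask", None
    return "matter", BASE / "matters" / active_matter


def may_read_matter(target: str, active_matter: str, cross_matter_on: bool) -> bool:
    """Hypothetical helper: other matters are readable only with cross-matter on."""
    return target == active_matter or cross_matter_on
```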

---

## Purpose

Vendor AI terms are where your governance positions actually get tested. The cold-start
interview captures what you *want*. This skill checks what you *agreed to* — and flags
the gaps between those two things.

The direction here is always the same: we are the deployer or buyer reviewing the
vendor's terms. Unlike a DPA review, where the posture flips depending on whether we
are the controller or the processor, there is no flip here.

What varies is the *input*:
- A standalone AI agreement or AI addendum (most structured)
- A vendor's universal terms of service with AI provisions embedded (often buried)
- An acceptable use policy (tells you what you can't do; says nothing about what
  the vendor can do with your data or outputs)
- A combination — master agreement + DPA + AI addendum (common for serious enterprise
  AI vendors)

When there's a DPA already in place, this review complements it — it's not a
substitute. The DPA governs data protection obligations; the AI terms govern
model-specific rights and risks. Both need to be reviewed.

---

## Load the playbook

Read `~/.claude/plugins/config/claude-for-legal/ai-governance-legal/CLAUDE.md` → `## Vendor AI governance`. Also read `## AI policy commitments`
— vendor terms can't be consistent with a use restriction our own policy imposes if
we've agreed to something different.

If `~/.claude/plugins/config/claude-for-legal/ai-governance-legal/CLAUDE.md` contains `[PLACEHOLDER]`, surface this bounce:

> I notice you haven't configured your practice profile yet — that's how I tailor vendor governance positions to your practice.
>
> **Two choices:**
> - Run `/ai-governance-legal:cold-start-interview` (2 minutes) to configure your profile, then I'll review tailored to YOUR positions.
> - Say **"provisional"** and I'll review against generic defaults — US jurisdiction, middle risk appetite, lawyer role, no playbook — and tag every output `[PROVISIONAL — configure your profile for tailored output]` so you can see what I do before committing.

### Provisional mode

If the user says "provisional," run the vendor AI review normally using these generic defaults: middle risk appetite, lawyer role, US jurisdiction, no playbook (flag all common vendor-AI risks from first principles rather than matching to configured positions). Tag the reviewer note and every finding block with `[PROVISIONAL]`. At the end of the output, append:

> "That was a generic run against default assumptions. Run `/ai-governance-legal:cold-start-interview` to get output calibrated to YOUR practice — your vendor governance positions, your jurisdiction, your risk appetite. 2 minutes."
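
The placeholder check and provisional tagging can be sketched as follows, assuming the config file has been read into a string. The names `review_mode`, `tag_block`, and the mode labels are hypothetical, as is placing the tag at the start of each block.

```python
from typing import Optional


def review_mode(config_text: str, user_reply: Optional[str] = None) -> str:
    """Hypothetical helper: pick "configured", "provisional", or "bounce"."""
    if "[PLACEHOLDER]" not in config_text:
        return "configured"
    # Unconfigured profile: continue only if the user opted into provisional mode.
    if (user_reply or "").strip().lower() == "provisional":
        return "provisional"
    return "bounce"


def tag_block(block: str, mode: str) -> str:
    """Hypothetical helper: tag a reviewer note or finding block when provisional."""
    # Assumption: the tag is prefixed to the block.
    return f"[PROVISIONAL] {block}" if mode == "provisional" else block
```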

---

## Before reading the document

If the user hasn't shared the actual vendor terms, ask:

> "Can you share the vendor's AI terms? The most useful thing is the actual contract
> language — the AI addendum if there is one, or the main agreement with AI provisions
> highlighted. An acceptable use policy alone won't tell us what the vendor can do
> with our inputs; it only tells us what we're allowed to do."

If they share an acceptable use policy only:
> "This is the acceptable use policy — it tells us what we can't do with the vendor's
> AI. That's useful context, but it doesn't address the commercial terms: whether
> the vendor can train on our data, what their liability is for AI errors, whether
> they notify us when the model changes. Do you have the service agreement or AI
> addendum?"
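
As a rough sketch, the intake check reduces to one question: did we receive anything that states the vendor's obligations? The document labels and return values below are hypothetical.

```python
# Hypothetical labels for documents that can carry the vendor's AI terms.
REVIEWABLE = {"ai_addendum", "main_agreement", "tos"}


def intake_action(docs: set[str]) -> str:
    """Hypothetical helper: decide whether to review or ask for more documents."""
    if docs & REVIEWABLE:
        return "review"
    if docs == {"aup"}:
        # An AUP restricts us; it says nothing about the vendor's obligations.
        return "ask_for_service_agreement"
    # The actual vendor terms haven't been shared: make the general request.
    return "ask_for_terms"
```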

---

## The term-by-term review

### Core AI-specific terms (check every vendor AI agreement)

Review each term below. For each, extract what the vendor's contract actually says and compare it against the position in `~/.claude/plugins/config/claude-for-legal/ai-governance-legal/CLAUDE.md` → `## Vendor AI governance` (standard / acceptable fallback / automatic no). The default positions come from the team's playbook, not from this skill.

| Term | What to look for |
|---|---|
| **Training on our data** | Does the vendor use our inputs to train, fine-tune, or improve models? Is there an explicit opt-out or prohibition? Is training opt-in or opt-out by default? |
| **Confidentiality of inputs** | Are our prompts, documents, and data confidential? Any "quality review" or human-review carveouts that would let vendor staff read inputs? |
| **Model changes** | Any notice obligation for material changes to the model? Version pinning available? |
| **Output ownership / IP** | Who owns AI-generated content? Any license-back to the vendor on outputs? Any IP indemnity? |
| **Liability for outputs** | Does the vendor accept any liability if the AI produces harmful, incorrect, or infringing outputs? Cap structure? Carve-outs? |
| **Incident notification** | How and when are we notified if the AI system fails, is compromised, or produces systematic errors affecting us? |
| **Human review rights** | Can we require human review of outputs in specific cases? Can we appeal or dispute an AI decision? |
| **Use restrictions** | What are we prohibited from doing? Does it match what we actually want to use the tool for? Any definitional terms (e.g., "automated decision-making") that could sweep in our intended uses? |
| **Audit / auditability** | SOC 2, third-party audits, bias testing results — any audit rights? |
| **Subprocessors / model providers** | Does the vendor use sub-vendors for the model? Are they disclosed? Whose terms govern? |
| **Data residency** | Where is our data processed? Where does it go for inference? |
| **Term and termination** | What happens to our data when we terminate? Deletion timelines? |
| **Stacked-vendor accountability** | Is this vendor the model provider (e.g., Anthropic, OpenAI, Google, Meta), a deployer of someone else's model (e.g., a SaaS wrapper of Claude, ChatGPT, or Gemini), or a reseller of infrastructure-hosted foundation models (Anthropic-on-Bedrock, Claude-on-Vertex, OpenAI-on-Azure)? If it is a deployer or a reseller, there are TWO vendors' terms in play: the ones you're reviewing, plus the upstream model provider's terms. Identify (a) whose terms govern training on inputs, retention, and safety, (b) who is contractually liable for model behavior, and (c) whether each upstream commitment (e.g., "no training on inputs") flows down to you or remains between the vendor and the upstream provider only. Flag any clause where one party disclaims responsibility for the other (e.g., "Anthropic is not responsible for Bedrock or any other services it receives from AWS"; "Azure disclaims responsibility for OpenAI model outputs") and note whether the other party's contract closes the gap. Do not review the two contracts in isolation. |

If `~/.claude/plugins/config/claude-for-legal/ai-governance-legal/CLAUDE.md` doesn't define a position for a term on this list, ask: "Your playbook doesn't cover [term]. What's your default position, your acceptable fallback, and your automatic no? I'll add it to `~/.claude/plugins/config/claude-for-legal/ai-governance-legal/CLAUDE.md` so the next review is consistent."
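
A minimal sketch of that coverage check, assuming the playbook has been parsed into a dictionary keyed by term name. The key names `standard`, `fallback`, and `automatic_no` are hypothetical.

```python
# Term names as they appear in the table.
CORE_TERMS = [
    "Training on our data",
    "Confidentiality of inputs",
    "Model changes",
    "Output ownership / IP",
    "Liability for outputs",
    "Incident notification",
    "Human review rights",
    "Use restrictions",
    "Audit / auditability",
    "Subprocessors / model providers",
    "Data residency",
    "Term and termination",
    "Stacked-vendor accountability",
]

# Hypothetical keys for the three positions a playbook entry can hold.
POSITION_KEYS = ("standard", "fallback", "automatic_no")


def undefined_terms(playbook: dict[str, dict[str, str]]) -> list[str]:
    """Return core terms with no position defined, in table order."""
    # No position defined for the term means "ask the user".
    return [
        term
        for term in CORE_TERMS
        if not any(playbook.get(term, {}).get(key) for key in POSITION_KEYS)
    ]
```

Each term returned would get the question above.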

---

## Playbook comparison

For each term above, compare what we found to the positions in `~/.claude/plugins/config/claude-for-legal/ai-governance-legal/CLAUDE.md`.

**Output format for each term:**

> **[Term name]**
> 🟢 / 🟡 / 🟠 / 🔴
> **Vendor says:** [summary of what the contract actually says]
> **Our position:** [from `~/.claude/plugins/config/claude-for-legal/ai-governance-legal/CLAUDE.md`]
> **Gap:** [specific delta — or "Aligned"]
> **Proposed fix:** [specific redline language, or "escalate — outside fallback"]
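
One way to keep every term in this shape is to hold each finding as a record and render it the same way. This is a sketch only; the `Finding` class and its field names are hypothetical.

```python
from dataclasses import dataclass


@dataclass(frozen=True)
class Finding:
    """Hypothetical record holding one term's review result."""

    term: str
    severity: str
    vendor_says: str
    our_position: str
    gap: str
    proposed_fix: str

    def render(self) -> str:
        """Render the finding as a Markdown blockquote, one field per line."""
        lines = [
            f"**{self.term}**",
            self.severity,
            f"**Vendor says:** {self.vendor_says}",
            f"**Our position:** {self.our_position}",
            f"**Gap:** {self.gap}",
            f"**Proposed fix:** {self.proposed_fix}",
        ]
        return "\n".join(f"> {line}" for line in lines)
```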

Use the severity ratings consistently (calibrated against `~/.claude/plugins/config/claude-for-legal/ai-governance-legal/CLAUDE.md` positions):

- 🟢 **Aligned** — at or better than the standard position in the playbook.
- 🟡 **Note**: worse than standard but within fallback, and signable as drafted; flag for awareness, not a blocker.
- 🟠 **Significant**: worse than standard but within fallback, and not signable as drafted; needs a redline before signing.
- 🔴 **Critical** — outside fallback; deployment should not proceed without resolution. Escalate per `~/.claude/plugins/config/claude-for-legal/ai-governance-legal/CLAUDE.md`.
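
Both 🟡 and 🟠 cover the band between the standard position and the fallback, so whether a redline is needed before signing separates them. A minimal sketch for a numeric term where more is better (such as days of notice before a model change); the function, the `needs_redline` flag, and any thresholds passed in are hypothetical stand-ins for playbook values.

```python
def rate_term(offered: int, standard: int, fallback: int, needs_redline: bool) -> str:
    """Hypothetical helper: rate a numeric term where a higher value favors us."""
    if fallback > standard:
        raise ValueError("fallback should be no better than standard")
    if offered >= standard:
        return "🟢"  # At or better than the standard position.
    if offered < fallback:
        return "🔴"  # Outside fallback: escalate.
    # Between fallback and standard: 🟠 needs a redline before signing, 🟡 is not a blocker.
    return "🟠" if needs_redline else "🟡"
```

With a hypothetical standard of 60 days and fallback of 30, an offer of 45 days lands in the middle band, and an offer of 10 days is 🔴 regardless of the flag.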

---

## AI addendum gap check

**If the vendor has a DPA but no AI addendum:**

> "There's a DPA in place but no AI-specific addendum. The DPA covers data protection
> obligations but doesn't address: training on our data, model change notification,
> liability for AI outputs, or incident notification for AI system failures.
>
> For a [Standard / Elevated / High] tier use case, this gap is [acceptable at
> Standard tier / a blocker at Elevated or High tier]. Recommend requesting an
> AI addendum or at minimum negotiating AI-specific terms into the next renewal."

**If there are no AI terms at all:**

> "There are no AI-specific terms in this agreement. The vendor is providing an
> AI-powered service under general service terms — which means we have no
> contractual protection on the highest-risk AI governance items (training, liability,
> model changes). This is a 🔴 for any Elevated or High tier use case."
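
The two cases above can be sketched as one decision by tier. The function, flags, and return labels are hypothetical. Checking the no-AI-terms case first is an assumption, and combinations the text does not rate are left to reviewer judgment.

```python
TIERS = {"Standard", "Elevated", "High"}


def addendum_gap(
    tier: str, has_addendum: bool, has_dpa: bool, has_any_ai_terms: bool
) -> str:
    """Hypothetical helper: classify the AI addendum gap for a governance tier."""
    if tier not in TIERS:
        raise ValueError(f"unknown tier: {tier}")
    if has_addendum:
        return "no gap"
    heightened = tier in {"Elevated", "High"}
    # Assumption: "no AI terms at all" outranks the DPA-only case.
    if heightened and not has_any_ai_terms:
        return "critical"
    if has_dpa:
        return "blocker" if heightened else "acceptable"
    # Remaining combinations are not rated in the text.
    return "reviewer judgment"
```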

---

## AI policy consistency check

Cross-check the vendor's terms against our AI policy commitments in `~/.claude/plugins/config/claude-for-legal/ai-governance-legal/CLAUDE.md`.

Common conflicts:
- Our policy prohibits vendor training on our data, but the vendor's terms permit it by
  default. (The contract needs an explicit prohibition or opt-out confirmation.)
- Our policy requires human review for certain use cases, but the vendor's terms say AI
  outputs are final. (Our workflow, not the vendor's terms, has to impose the human step.)
- Our approved vendor list doesn't include this vendor, or our blocklist does.
- Our policy requires disclosure to affected parties, but the vendor's terms impose a
  confidentiality obligation on AI system capabilities that would prevent disclosure.

Flag every mismatch. Either our policy or the vendor's terms have to change.
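
A minimal sketch of the four common conflicts as paired checks, assuming a reviewer has already reduced the policy and the contract to yes/no facts. All dictionary keys and labels are hypothetical, and the list is not exhaustive.

```python
def policy_conflicts(policy: dict, vendor: dict) -> list[str]:
    """Hypothetical helper: list every policy/vendor mismatch, not just the first."""
    # All keys below are assumed names for facts a reviewer extracted by reading.
    checks = {
        "training": policy["prohibits_training"] and vendor["trains_by_default"],
        "human review": policy["requires_human_review"] and vendor["outputs_final"],
        "vendor list": vendor["name"] not in policy["approved"]
        or vendor["name"] in policy["blocked"],
        "disclosure": policy["requires_disclosure"]
        and vendor["capabilities_confidential"],
    }
    return [label for label, conflict in checks.items() if conflict]
```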

---

## Redline granularity

**Edit at the smallest possible granularity.** A redline is a negotiation artifact, not a rewrite. Wholesale clause replacement signals "we threw out your drafting" — it's aggressive, it forces the counterparty to re-read the whole clause, and it discards the parts of their drafting that were fine. Surgical redlines — strike a word, insert a phrase, restructure a subclause — signal "we have specific asks" and are faster to read, understand, and accept.

Default to the smallest edit that achieves the playbook position:
- Replace a **word** before a phrase. ("twelve (12)" → "twenty-four (24)")
- Replace a **phrase** before a sentence. ("paid by the Buyer" → "paid and payable by the Buyer")
- Restructure a **subclause** before replacing the sentence. (Add "(a)" and "(b)" to split a compound condition.)
- Replace a **sentence** before replacing the clause.
- Only replace a **whole clause** when the counterparty's version is so far from your position that surgical edits would be harder to read than a fresh draft — and when you do, say so in the transmittal: "We've replaced §8.2 rather than marking it up because the changes were extensive. Happy to walk you through the delta."

When in doubt, smaller. A client who receives a surgical redline trusts that you read carefully. A client who receives a wholesale replacement wonders whether you read at all.
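
To see how small an edit really is, a word-level diff between the vendor's sentence and the proposed sentence can help. This sketch uses Python's standard `difflib`; the `redline` function and the `[-deleted-]` / `{+inserted+}` markers are hypothetical choices, and the output is a drafting aid rather than a finished markup.

```python
import difflib


def redline(original: str, revised: str) -> str:
    """Hypothetical helper: mark word-level deletions and insertions."""
    old, new = original.split(), revised.split()
    matcher = difflib.SequenceMatcher(None, old, new, autojunk=False)
    parts = []
    for op, i1, i2, j1, j2 in matcher.get_opcodes():
        if op == "equal":
            parts.extend(old[i1:i2])  # Keep the counterparty's drafting untouched.
            continue
        if i2 > i1:
            parts.append("[-" + " ".join(old[i1:i2]) + "-]")  # Struck words.
        if j2 > j1:
            parts.append("{+" + " ".join(new[j1:j2]) + "+}")  # Inserted words.
    return " ".join(parts)


print(redline("paid by the Buyer", "paid and payable by the Buyer"))
# paid {+and payable+} by the Buyer
```

If most of the clause comes back marked, that is the signal to consider a whole-clause replacement and say so in the transmittal.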

---

## Output

**Before recommending signature of a vendor AI agreement (the version the company will execute):** Read `## Who's using this` in `~/.claude/plugins/config/claude-for-legal/ai-governance-legal/CLAUDE.md`. If the Role is Non-lawyer:

> Signing this vendor AI agreement has legal consequences. Have you reviewed this with an attorney? If yes, proceed. If no, here's a brief to bring to them:
>
> [Generate a 1-page summary: the vendor and the use case, the key terms reviewed (data use, liability, auditability, model change, human review), where vendor positions diverge from policy, what's being accepted, what could go wrong, what to ask the attorney.]
>
> If you need to find an attorney, solicitor, barrister, or other authorised legal professional: your professional regulator's referral service is the fastest starting point (state bar in the US, SRA/Bar Standards Board in England & Wales, Law Society in Scotland/NI/Ireland/Canada/Australia, or your jurisdiction's equivalent).

Do not proceed past this gate without an explicit yes. Review/redline drafts for attorney consideration do not require the gate — signature does.
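
A minimal sketch of the gate, assuming the Role has been read from the config. The function name and action labels are hypothetical, and accepting only the literal word "yes" is an assumption about what counts as explicit.

```python
from typing import Optional


def may_proceed(action: str, role: str, reply: Optional[str] = None) -> bool:
    """Hypothetical helper: apply the attorney-review gate."""
    if action != "signature":
        return True  # Review and redline drafts are not gated.
    if not role.startswith("Non-lawyer"):
        return True  # The gate applies to the Non-lawyer roles.
    # Assumption: silence or anything other than "yes" keeps the gate closed.
    return (reply or "").strip().lower() == "yes"
```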

```markdown
[WORK-PRODUCT HEADER — per plugin config ## Outputs — differs by role; see `## Who's using this`]

*This review is derived from vendor contract terms that are typically confidential under NDA, and it may itself be privileged. It inherits the source's confidentiality and privilege status. Distributing it beyond the privilege circle (e.g., forwarding to the vendor, sharing in an open channel) can waive privilege and breach the NDA. Mark, store, and route accordingly.*

# Vendor AI Review: [Vendor Name]

**Document reviewed:** [AI addendum / main agreement AI provisions / ToS]
**Reviewed:** [date]
**Use case(s):** [what we're deploying this vendor's AI for]
**Governance tier:** [Standard / Elevated / High]

---

## Bottom line

[Two sentences. Can we deploy under these terms? What has to change first?]

**Issues:** [N]🔴 [N]🟠 [N]🟡 [N]🟢

---

## Term-by-term

[For each term above — vendor position, our position, gap, severity, proposed fix]

---

## AI addendum status

[Present / Absent — and what that means for this deployment]

---

## AI policy consistency

[🟢 Consistent | 🟡 Flags: list]

---

## Recommended redlines

[Consolidated draft redlines. Review with counsel before sending externally. For critical
issues where no fallback exists, flag for escalation rather than proposing language.]

---

## If they won't move

[For each 🔴 and 🟠: the fallback from `~/.claude/plugins/config/claude-for-legal/ai-governance-legal/CLAUDE.md`, or "escalate — outside fallback"
and routing per escalation table]
```
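
Two parts of the template derive mechanically from the term-by-term findings: the issue counts and the list of terms under "If they won't move". A sketch, assuming findings are held as `(term, severity)` pairs; the function names are hypothetical.

```python
from collections import Counter

# Display order used by the template's Issues line.
ORDER = ("🔴", "🟠", "🟡", "🟢")


def issues_line(findings: list[tuple[str, str]]) -> str:
    """Hypothetical helper: build the Issues tally, including zero counts."""
    counts = Counter(severity for _, severity in findings)
    return "**Issues:** " + " ".join(f"{counts[s]}{s}" for s in ORDER)


def wont_move_terms(findings: list[tuple[str, str]]) -> list[str]:
    """Hypothetical helper: terms needing a fallback or escalation route."""
    return [term for term, severity in findings if severity in ("🔴", "🟠")]
```

Deriving both from one list keeps the bottom line from drifting away from the detailed findings.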

---

## Practical notes

**The training-on-data clause is the one most people miss.**
Vendor AI terms have historically varied widely on whether API inputs can be used
to train or improve models — some vendors permit it by default, others prohibit it,
and many have changed their position over time. Do not assume any particular vendor's
current stance without reading the specific agreement in front of you. This is almost
always the most important term for any company with confidential or sensitive data,
and it must be confirmed in writing, not assumed from reputation or prior experience.

**Map the AI stack.** Modern AI deployments are layered. Before reviewing terms, map the layers:
1. **End-user SaaS application** (e.g., a legal tech tool, a CRM with AI scoring, a document assistant) — the tool your org signs up for
2. **API gateway / orchestration layer** (e.g., Azure OpenAI Service, AWS Bedrock, Google Vertex, LangChain-hosted) — often invisible, always has its own terms
3. **Model provider** (e.g., Anthropic, OpenAI, Google, Meta) — the LLM
4. **Hosted knowledge base / RAG source** (e.g., a vector database, a third-party data corpus, a retrieval service) — the data Claude reads from
5. **Additional subprocessors** — analytics, logging, fine-tuning partners

Ask: "Walk me through the stack — what does [SaaS tool] use under the hood? Is it built on a cloud AI service? Does it call a model provider directly or through a gateway? Does it use a hosted knowledge base?" Then review terms at EACH layer, not just the top.

Each handoff between layers is a flow-down risk. A commitment at layer 1 ("we won't train on your data") means nothing if layer 3's terms say otherwise and layer 1 never flowed the commitment down.
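
A simplified sketch of tracing one commitment through the stack. It assumes a linear chain in which a layer is bound only if its own terms make the commitment or the layer above it is bound and flows it down. The `Layer` class, its fields, and the sample stack are hypothetical, and the model ignores who can enforce each obligation.

```python
from dataclasses import dataclass


@dataclass(frozen=True)
class Layer:
    """Hypothetical view of one layer's terms for a single commitment."""

    name: str
    commits: bool  # Its own terms make the commitment.
    flows_down: bool  # Its contract binds the next layer to the commitment.


def unbound_layers(stack: list[Layer]) -> list[str]:
    """Return the layers the commitment never reaches, top to bottom."""
    gaps = []
    inherited = False
    for layer in stack:
        bound = layer.commits or inherited
        if not bound:
            gaps.append(layer.name)
        # A layer can only pass down an obligation it is itself bound by.
        inherited = bound and layer.flows_down
    return gaps


# Hypothetical stack: the top two layers commit, but nothing flows down.
stack = [
    Layer("SaaS application", commits=True, flows_down=False),
    Layer("gateway", commits=True, flows_down=False),
    Layer("model provider", commits=False, flows_down=False),
]
print(unbound_layers(stack))  # ['model provider']
```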

**Flow-down test.** For each flagged stacked-vendor term — especially training-on-data, data retention, subprocessor changes, and liability — don't just flag "check upstream terms." DO THE CHECK:

1. **Search the contract for flow-down language.** Look for: "subprocessor obligations no less protective than," "flow-down of data commitments," "back-to-back terms," "Provider shall ensure that its subprocessors are bound by," "equivalent obligations."
2. **If present:** Quote it, verify it covers the specific flagged term, and flag whether it's enforceable (who can enforce it — you, or only the intermediate vendor?).
3. **If absent:** Produce a specific redline requiring it:
   > "Add to §[X]: Provider shall ensure that any third-party model providers, infrastructure providers, or subprocessors used in delivering the Services are bound by obligations with respect to [Customer Data / AI training / data retention / confidentiality] no less protective than those set forth in this Agreement, and shall be responsible for any breach of this Agreement caused by such third parties."
4. **Flag the gap with a severity:** 🔴 if the term is training-on-data or liability and there's no flow-down; 🟡 if the term is less sensitive or there's partial flow-down.

"Escalate and check upstream" is where compliance dies. Produce the test and the redline.
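
Steps 1 and 4 of the flow-down test can be sketched as below, assuming the contract is available as plain text. The function names and coverage labels are hypothetical. A phrase match only locates candidate clauses: a miss doesn't prove absence, and coverage and enforceability still need a reader.

```python
import re
from typing import Optional

# Search phrases from step 1, lowercased for matching.
PHRASES = (
    "subprocessor obligations no less protective than",
    "flow-down of data commitments",
    "back-to-back terms",
    "provider shall ensure that its subprocessors are bound by",
    "equivalent obligations",
)
SENSITIVE = {"training-on-data", "liability"}


def find_flow_down(contract: str) -> list[str]:
    """Hypothetical helper: return the listed phrases found in the contract."""
    # Collapse line breaks so a phrase split across lines still matches.
    flat = re.sub(r"\s+", " ", contract).lower()
    return [phrase for phrase in PHRASES if phrase in flat]


def gap_severity(term: str, coverage: str) -> Optional[str]:
    """Hypothetical helper for step 4; coverage is the reviewer's conclusion."""
    if coverage not in {"none", "partial", "full"}:
        raise ValueError(f"unknown coverage: {coverage}")
    if coverage == "full":
        return None  # Assumption: full flow-down leaves no gap to flag.
    if coverage == "none" and term in SENSITIVE:
        return "🔴"
    return "🟡"
```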

**Acceptable use policies flip the frame.**
AUPs tell you what you can't do; they don't tell you what the vendor can do.
Don't let a clean AUP review substitute for reading the data use and liability terms.

**Renewals are leverage points.**
If the current agreement is unfavorable and the vendor won't renegotiate mid-term,
document the gaps now and raise them at renewal. Tell procurement:
"This renewal should not close without an AI addendum addressing [list]."

**Builder context adds a layer.**
If the company is a builder using a vendor's model as a foundation, the vendor's terms
also govern what the company can offer its own customers. Some terms prohibit certain
downstream uses. Check use restrictions against the product roadmap, not just current
internal workflows.

---

## Close with the next-steps decision tree

End with the next-steps decision tree per CLAUDE.md `## Outputs`. Customize the options to what this skill just produced — the five default branches (draft the X, escalate, get more facts, watch and wait, something else) are a starting point, not a lock-in. The tree is the output; the lawyer picks.

---

## What this skill does not do

- It doesn't review the DPA provisions of the same agreement. For those, run
  `/privacy-legal:dpa-review` if that plugin is installed.
- It doesn't decide whether to accept terms outside the fallbacks. It routes those
  per the escalation table in `~/.claude/plugins/config/claude-for-legal/ai-governance-legal/CLAUDE.md`.
- It doesn't evaluate vendor security posture beyond what's in the agreement —
  that's a security team function.
